# Attack surface analysis: the details

An attack surface analysis follows the method in Anthropic's research post [Using Claude to reduce the attack surface of code](https://www.anthropic.com/research/attack-surface-reduction), but only by reading your code: it leaves out the method's checks that build and run the code. It does not hunt for vulnerabilities, so it does not replace a scan.

## Confirmation

The analysis can take one to two and a half hours and uses many tokens, so it asks you to confirm before it starts anything. A request that already accepts the cost counts as that confirmation: "run an attack surface analysis; I understand it takes long and uses a lot of tokens".

- Leave Claude Code open until the analysis has finished.
- Leave the checkout as it is while the analysis runs. A change normally stops the analysis once the current stage ends, and makes the report read `unverified`.
- Run the analysis in auto mode.
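
An editor, formatter or file watcher can change the checkout without you noticing. One way to check is to fingerprint it before and after the run. This is a minimal sketch, not how the plugin detects changes: `fingerprint` is a hypothetical helper, and skipping `.git` and the `CLAUDE-SECURITY-` output folders is an assumption.

```python
import hashlib
from pathlib import Path


def fingerprint(root):
    """Hypothetical helper: one hash over the path and content of every file."""
    root = Path(root)
    digest = hashlib.sha256()
    for path in sorted(root.rglob("*")):  # sorted, so the order is stable
        rel = path.relative_to(root)
        top = rel.parts[0]
        # Assumption: Git metadata and the analysis output are not "changes".
        if top == ".git" or top.startswith("CLAUDE-SECURITY-"):
            continue
        if path.is_file():
            # Include the path, so a rename also changes the hash.
            digest.update(rel.as_posix().encode() + b"\0")
            digest.update(hashlib.sha256(path.read_bytes()).digest())
    return digest.hexdigest()
```

If the two hashes differ, something edited, added, renamed or removed a file during the run.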

## Getting started

Type `/claude-security:attack-surface-analysis`, or ask in plain words ("run an attack surface analysis of this repository"). Open Claude Code at the repository's root: the analysis covers the whole checkout, and refuses to start in a subfolder.
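
If you are unsure which folder is the root, a short sketch can find it. It assumes the checkout is a Git one; `find_checkout_root` is a hypothetical helper, not the check the plugin itself runs.

```python
from pathlib import Path


def find_checkout_root(start):
    """Hypothetical helper: the nearest folder at or above start that holds .git."""
    start = Path(start).resolve()
    for folder in (start, *start.parents):
        # Assumption: a Git checkout. .git is a directory in a clone and a
        # file in a worktree or submodule, so test only that it exists.
        if (folder / ".git").exists():
            return folder
    return None  # not inside a Git checkout
```

When `find_checkout_root(".")` differs from the current folder, you are in a subfolder; `git rev-parse --show-toplevel` answers the same question from a shell.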

## The stages

The analysis runs these stages in order. You can also ask for just one or two of them.

| Stage | What it looks for | What you get |
| --- | --- | --- |
| **Default attack surface reduction** | Code that the default configuration reaches but default functionality never uses | Patch files that close that code off, and a regression suite to test them with |
| **Early reachability audit** | Sensitive code that an attacker can reach before login, or without the victim doing anything | A ranked inventory that separates what must run early from what does so by accident |
| **Configuration interaction audit** | Combinations of options that silently switch off a security feature | Findings with the exact options and values, and proposed fixes as patch files |
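
A toy model shows the kind of problem the configuration interaction audit looks for: a security option that is switched on but has no effect under certain other values. All names here (`verify_tls`, `use_proxy`, `debug` and both functions) are hypothetical. The sketch tries every combination by running the model, whereas the audit finds such cases by reading code.

```python
from itertools import product

# Hypothetical options and the values each one can take.
OPTIONS = {
    "verify_tls": [True, False],
    "use_proxy": [False, True],
    "debug": [False, True],
}


def tls_check_runs(cfg):
    """Hypothetical application logic with a hidden interaction."""
    if cfg["use_proxy"] and cfg["debug"]:
        return False  # this branch skips the check, whatever verify_tls says
    return cfg["verify_tls"]


def silent_disables(options, switch, feature_runs):
    """Return each combination where switch is on but the feature does not run."""
    hits = []
    for values in product(*options.values()):
        cfg = dict(zip(options, values))
        if cfg[switch] and not feature_runs(cfg):
            hits.append(cfg)
    return hits


print(silent_disables(OPTIONS, "verify_tls", tls_check_runs))
# [{'verify_tls': True, 'use_proxy': True, 'debug': True}]
```

Neither `use_proxy` nor `debug` disables the check alone, which is why such a finding names the exact options and values.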

## How a finding earns its place

Each finding needs a recorded trace through the code. A second agent, which is not given that trace, then tries to prove the finding wrong. Only what that agent confirms is reported as a finding; refuted and unresolved candidates are listed separately.
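
That rule can be sketched as a small sorting step. `Candidate`, `triage`, the `challenge` callback that stands in for the second agent, and the verdict strings are all hypothetical.

```python
from dataclasses import dataclass


@dataclass
class Candidate:
    """Hypothetical shape of a proposed finding."""
    claim: str
    trace: list  # the recorded steps through the code


def triage(candidates, challenge):
    """Sort candidates by the verdict of an independent challenger."""
    report = {"findings": [], "refuted": [], "unresolved": []}
    for candidate in candidates:
        verdict = challenge(candidate.claim)  # the trace is withheld
        if verdict == "confirmed":
            report["findings"].append(candidate)
        elif verdict == "refuted":
            report["refuted"].append(candidate)
        else:
            report["unresolved"].append(candidate)
    return report
```

Because `challenge` is not given the trace, it has to reach a verdict without leaning on the first agent's reasoning.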

## What the agents may do

The agents are told to read your code, never to build, install or run any of it, and to make no network calls. These are instructions, not an enforced boundary: the analysis runs in your session, under the same trust model as a scan (see [Where it runs](README.md#where-it-runs)). The skill pre-approves reads of any file. It pre-approves no writes and no commands.

## Where the results go

The analysis writes the same report files as a scan, into `CLAUDE-SECURITY-<timestamp>/` in the folder where you started Claude Code. `CLAUDE-SECURITY-RESULTS.md` is the one to read. It is marked `verified` or `unverified`, and an `unverified` report says why. Its Coverage section says what each stage left out. Each stage has its own folder, with its report, full lists and evidence. Patches are in `attack-surface-patches/`, with `PATCHES.md` as their index.

- A finding's id (`claudeSecurityPluginFindingId`) changes when the line it points to moves.
- "Suggest patches" does not accept this folder as input: an analysis writes its own patches.

## Patches

Each proposed change is a patch file that you apply when you choose. `PATCHES.md` says which patches are ready, which are set aside and why, and which may clash with each other. No patch has been tested, so read each one before you apply it. Apply the regression suite's patch first, and run the suite before and after you apply the patches that it tests.
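
That order can be sketched as follows, for patches you have already read. It assumes a Git checkout and patch files that `git apply` accepts. `try_patches` is a hypothetical helper; the patch paths come from your `PATCHES.md`, and `suite_cmd` is whatever command runs the regression suite in your project.

```python
import subprocess


def try_patches(repo, suite_patch, patches, suite_cmd, run=subprocess.run):
    """Hypothetical helper: the suite's exit codes before and after patching."""

    def apply(patch):
        # Assumption: git apply accepts these files. By default it leaves the
        # working tree untouched if any hunk fails; check=True then raises.
        run(["git", "apply", str(patch)], cwd=repo, check=True)

    apply(suite_patch)                            # 1. add the regression suite
    before = run(suite_cmd, cwd=repo).returncode  # 2. baseline run
    for patch in patches:                         # 3. the patches it tests
        apply(patch)
    after = run(suite_cmd, cwd=repo).returncode   # 4. run to compare
    return before, after
```

Patch paths must be absolute or relative to `repo`. The baseline run tells you whether a later failure comes from a patch or was already there; passing one patch at a time on a clean checkout narrows a failure down further.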

## Disclosure

The agents are told not to publish or report anything; disclosure is up to you.
