# Claude Security Plugin for Claude Code in GitHub Actions

## Getting started

This action scans code for security vulnerabilities in two ways. You can use either or both.

| | [Pull request review](#pull-request-reviews) | [Scheduled scan](#scheduled-scans) |
| --- | --- | --- |
| Use it to | Catch flaws before they merge | Find flaws in existing code |
| Scans | Each pull request's changes | The whole repository |
| Result | A review, and later its suggested fixes | A report in the job summary |
| Time | Minutes to tens of minutes, based on PR size | Minutes to hours, based on repository size and model |

**Before you start,** read these points and the [Limits](#limits):

- Use the action only where you trust everyone who can push (see [SECURITY.md](SECURITY.md)). Text in a pull request can steer the scan, and the scan can run the pull request's code. Anyone who can push can also edit the workflow, use its model credential and pass the check.
- By default, a pull request from a fork fails the job. See [External branches](#external-branches).
- On a public repository, a review or job summary can disclose a live vulnerability. If that is a concern, [scan locally](README.md) instead of in CI.
- Scanning in a merge queue, or on push events, is not supported.
- Use GitHub-hosted Linux runners on GitHub.com. GHE.com (data residency) and GitHub Enterprise Server are not supported.

## Prerequisites

The samples below authenticate with a Claude API key. We recommend [workload identity federation](#setup-with-workload-identity-federation) instead, because it keeps no secret in the repository. For an [alternative authentication method](#alternative-authentication-and-providers), such as Google Cloud, Bedrock or Foundry, follow its section in place of step 1.

1. **Create a Claude API key** in the [Claude Console](https://platform.claude.com/docs/en/get-api-key). We recommend creating it in a standalone workspace for this job alone, with a monthly spend limit, rather than in the Default Workspace. Scope the key by selecting that workspace in the key's form: an unscoped key is not limited to one workspace, and fails this job (HTTP 400). Save the key as the repository secret `ANTHROPIC_API_KEY` (**Settings** → **Secrets and variables** → **Actions**).
2. **If your organization [allows only listed actions](https://docs.github.com/en/organizations/managing-organization-settings/disabling-or-limiting-github-actions-for-your-organization#allowing-select-actions-and-reusable-workflows-to-run),** also allow `anthropics/claude-code-action`, `oven-sh/setup-bun` and `actions/upload-artifact`.
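
You can also save the secret from step 1 in a terminal. A minimal sketch, assuming the GitHub CLI is signed in with rights to manage the repository's secrets; the helper name `save_api_key` is hypothetical:

```bash
# Hypothetical helper: store the key as a repository secret.
# With no --body flag, gh prompts for the value (or reads standard input),
# so the key stays out of the shell history.
save_api_key() {
  repo="$1" # OWNER/REPO
  gh secret set ANTHROPIC_API_KEY --repo "$repo"
}
```

Run it as `save_api_key OWNER/REPO`, and paste the key at the prompt.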

## Pull request reviews

Catch flaws while they are cheap to fix. The author sees each finding on the pull request, often with a suggested fix, and you can block the merge on serious ones.

Save this as `.github/workflows/claude-security.yml`:

```yaml
name: Claude Security plugin

on:
  pull_request:
    # Scan when a pull request opens, gets commits, leaves draft or changes its base branch.
    # Keep ready_for_review: drafts pass with no scan, so a draft must be scanned when it is marked ready.
    types: [opened, synchronize, reopened, ready_for_review, edited]
  # With a merge queue, uncomment the next line: the job is skipped there, which counts as passing.
  # merge_group:

permissions:
  actions: read
  contents: read
  pull-requests: write

concurrency:
  group: claude-security-${{ github.event.pull_request.number || github.ref }}
  cancel-in-progress: ${{ github.event.action != 'edited' || github.event.changes.base != null }}

jobs:
  # To block merges, make this job a required status check. First read "Blocking the merge".
  claude-security:
    # Keep this: it skips the merge queue, and Dependabot's runs on branches of your repository. Skipped runs pass.
    if: >-
      github.event_name != 'merge_group'
      && (github.actor != 'dependabot[bot]'
      || github.event.pull_request.head.repo.full_name != github.repository)
    runs-on: ubuntu-24.04 # Keep this: only GitHub-hosted Linux runners work.
    timeout-minutes: 240
    outputs:
      report: ${{ steps.claude-security.outputs.report }}
    steps: &steps
      # Keep this step as it is.
      - uses: actions/checkout@v5
        with:
          ref: ${{ github.event.pull_request.head.sha }}
          fetch-depth: 0
          persist-credentials: false

      - id: claude-security
        uses: anthropics/claude-plugins-official/plugins/claude-security@COMMIT_SHA # A release's full commit. See "Limits".
        with:
          anthropic_api_key: ${{ secrets.ANTHROPIC_API_KEY }}
          # Draft fixes in the second job. "false" leaves them out.
          suggest_patches: later
          # Empty in the first job. The second job passes the first job's report.
          report: ${{ needs.claude-security.outputs.report }}
          # Uncomment an input to use it. "Inputs" lists all options.
          #
          # Which findings fail the job. If it is a required check, they block the merge.
          #   confident-high  CRITICAL or HIGH, of high confidence
          #   high            any CRITICAL or HIGH (the default)
          #   medium          any CRITICAL, HIGH or MEDIUM
          #   any             any finding
          #   never           no finding
          # fail_on: medium
          #
          # change_scan_effort: high  # Search harder, at a higher cost.
          # scan_drafts: "true"       # Also scan draft pull requests.
          # model: opus               # See "Choosing the model".
          # fast_mode: "true"         # Faster scans at a higher price. See "Inputs".

      # Keep this step as it is: without it, "Re-run all jobs" posts the comments again.
      - name: Receipt ${{ steps.claude-security.outputs.receipt }}
        if: always()
        run: "true"

  # Suggested fixes, after the first job has ended. The same steps.
  # To draft fixes in the first job, delete this job, the first job's outputs, and the
  # lines suggest_patches and report with their comments.
  claude-security-fixes:
    needs: claude-security
    if: ${{ !cancelled() && needs.claude-security.outputs.report != '' }}
    runs-on: ubuntu-24.04
    timeout-minutes: 240
    steps: *steps
```

**Try it.** Open a pull request, not a draft, that adds the workflow file. To see a finding fail the check, take code that your product runs and add an obvious flaw, such as a shell command built from a request parameter. A flaw in unused code can go unreported. Keep the flaw out of preview deployments, and remove it before you merge.

Each scan posts one comment review, never an approval or a request for changes, and uploads a small artifact as its receipt. With `suggest_patches: later`, a second review follows with the suggested fixes (about 9 to 13 minutes after the first, on a small pull request) and has a receipt of its own. The line under the review's heading says whether the check passes, and why. AI agents write each suggested fix: review it before you commit it.

### Blocking the merge

A failed job blocks the merge only if it is a required status check. In the sample, that is the first job, `claude-security`. The job fails unless the verdict is `pass`, or the run passes without one (`skipped`). The sample above lists the values of `fail_on`.

- AI agents set each severity and confidence, and both can change between runs. `fail_on: medium` catches more flaws, and blocks more merges. `confident-high` blocks fewer, and passes a real CRITICAL or HIGH finding of medium or low confidence.
- A finding that an earlier run commented on can still count, at its earlier severity, in a run that neither reports it again nor finds it fixed. It stops counting when the commented lines change and their code leaves the diff.
- An unverified report, or a scan that lost agents, fails the job under every value but `never`. Even under `never`, the job fails if the scan fails, runs outside auto mode, or reports a lower tier than the job's `scan_effort`. It also fails if the scan leaves no complete report, unless the pull request changes no files.
- A scan of a sparse checkout, or one that skipped a top-level folder, can still pass.
- Flaws that the review's agents judge older than the pull request do not fail the job by themselves.
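
To compare the values of `fail_on`, here is the per-finding rule from the sample's comments, written as a function. It is a sketch, not the action's code: the name `finding_fails` is the sketch's own, and it leaves out the other causes of failure listed above.

```bash
# Hypothetical model of fail_on for one finding. Exit status 0 means "fails the job".
# Severity and confidence are both in upper case.
finding_fails() {
  fail_on="$1" severity="$2" confidence="$3"
  case "$fail_on:$severity" in
    # Only this value looks at confidence.
    confident-high:CRITICAL | confident-high:HIGH) [ "$confidence" = HIGH ] ;;
    high:CRITICAL | high:HIGH) true ;;
    medium:CRITICAL | medium:HIGH | medium:MEDIUM) true ;;
    any:*) true ;;
    # never, or a severity below the threshold.
    *) false ;;
  esac
}

# A HIGH finding of medium confidence, under two values.
if finding_fails high HIGH MEDIUM; then echo fails; else echo passes; fi           # fails
if finding_fails confident-high HIGH MEDIUM; then echo fails; else echo passes; fi # passes
```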

**A required check can turn green on a commit whose scan failed**, for example by a manual run, a re-run, or another pull request with the same head. So:

- Keep `schedule:` and `workflow_dispatch:` in a [second workflow](#scheduled-scans), whose job has another name.
- After a change of base branch, do not re-run an older run.
- Do not skip the job for external branches: a skipped job counts as passing.
- Run one copy of the job on pull requests.
- Do not build a step's name from a pull request's text.
- After a force-push to the base branch, or a change of base made with `GITHUB_TOKEN`, push a commit.
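
For the last point, an empty commit gives the pull request a new head. A minimal sketch, assuming the remote is `origin` and that an empty commit is enough to start a fresh scan; the helper name `rescan_pull_request` is hypothetical:

```bash
# Hypothetical helper: push an empty commit to a pull request's branch.
rescan_pull_request() {
  branch="$1"
  git switch "$branch" &&
    git pull --ff-only origin "$branch" &&
    # --only with --allow-empty and no paths leaves staged changes out of the commit.
    git commit --allow-empty --only -m "Start a new scan" &&
    git push origin "$branch"
}
```

Push with your own credentials: a push made with `GITHUB_TOKEN` starts no workflow run.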

### External branches

By default, the job fails for a pull request whose branch is in another repository, such as a fork. Its author needs no push rights, yet could steer the scan to run the branch's code and spend your model credential.

`dangerously_scan_external_branches: true` lets the action continue for every such branch. We discourage it. Use it only if a person with write access trusts the submitter. The better option is for that person to read the change, and then open a pull request from a branch of your repository.
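
One way to open that copy is sketched here, assuming the remote is `origin` and the GitHub CLI is signed in. Both helper names are hypothetical.

```bash
# Hypothetical helper, step 1: copy the pull request's head to a local branch, and show the change.
fetch_external_pr() {
  pr="$1" branch="$2" base="$3"
  git fetch origin "$base" "pull/$pr/head:$branch" &&
    git diff "origin/$base...$branch"
}

# Hypothetical helper, step 2: after you have read the diff, publish that same branch.
publish_reviewed_pr() {
  pr="$1" branch="$2" base="$3"
  git push origin "$branch" &&
    gh pr create --base "$base" --head "$branch" \
      --title "Reviewed copy of #$pr" --body "Copied from #$pr after review."
}
```

The two steps are separate so that you push the commits you read, even if the submitter pushes more in between. The title and body are your own text, not the submitter's.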

- Leave GitHub's [settings](https://docs.github.com/en/repositories/managing-your-repositorys-settings-and-features/enabling-features-for-your-repository/managing-github-actions-settings-for-a-repository) "Send write tokens to workflows from pull requests" and "Send secrets to workflows from pull requests" off.
- Your own steps before the action run for an external branch too. Give each install or sign-in step this condition:

```yaml
        if: github.event.pull_request.head.repo.full_name == github.repository || !github.event.pull_request
```

## Scheduled scans

A pull request review looks for flaws in the change. A scheduled scan looks at the whole repository, so it can also find flaws in code that merged before you added the action, or that a review missed.

Save this as a second file, `.github/workflows/claude-security-scheduled.yml`:

```yaml
name: Claude Security plugin (scheduled)

on:
  schedule:
    - cron: "23 4 * * 1" # Mondays at 04:23 UTC, on the default branch. Pick your own day and time.
  workflow_dispatch: # A manual run, on a branch that you choose.

permissions:
  contents: read

jobs:
  # Keep this name different from the pull request job's. See "Blocking the merge".
  claude-security-scheduled:
    runs-on: ubuntu-24.04 # Keep this: only GitHub-hosted Linux runners work.
    timeout-minutes: 360
    steps:
      # Keep this step as it is.
      - uses: actions/checkout@v5
        with:
          fetch-depth: 0
          persist-credentials: false

      - uses: anthropics/claude-plugins-official/plugins/claude-security@COMMIT_SHA # A release's full commit. See "Limits".
        with:
          anthropic_api_key: ${{ secrets.ANTHROPIC_API_KEY }}
          # scan_effort: low                       # low, medium (the default) or high.
          model: opus                              # See "Choosing the model".
          # scheduled_fail_on: never               # Do not fail on findings. See "Inputs".
          # allowed_bots: github-merge-queue[bot]  # See "Scheduled scans".
```

**Try it.** Merge the file, then start the workflow from the **Actions** tab. A whole-repository scan can take hours and cost much more than a review, even on a small repository. It can also exceed the job's time limit, and in that case it leaves no report. Fable, the default model, costs several times as much as Opus here, so this sample uses Opus. Check the first run's time and cost. To cut both, lower `scan_effort` or change `model`.
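
The same manual run can start from a terminal. A minimal sketch, assuming the GitHub CLI runs inside a clone of the repository; both helper names are hypothetical:

```bash
workflow=claude-security-scheduled.yml

# Hypothetical helper: start a manual run on a branch that you choose.
start_scan() {
  gh workflow run "$workflow" --ref "$1"
}

# Hypothetical helper: show the latest run's result and timestamps.
last_scan() {
  gh run list --workflow "$workflow" --limit 1 --json conclusion,startedAt,updatedAt,url
}
```

Once the run has ended, the gap from `startedAt` to `updatedAt` roughly gives its duration. The output does not show the cost.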

- The report is in the job summary, with no suggested fixes. If any finding is a hard-coded credential, the summary gives only each finding's location, severity and CWE.
- The scan can set aside folders with no product code, such as tests. The report's Coverage section names them.
- GitHub usually runs a schedule as whoever last changed its `cron` line. If that is an app, such as a merge queue, the job fails unless `allowed_bots` names it.
- To track findings as alerts, add [code scanning](#code-scanning).

## Alternative authentication and providers

Each method changes a few lines of your workflow files. For example, with Bedrock:

```diff
 permissions:
   contents: read
+  id-token: write

       - uses: actions/checkout@v5
         # ...

+      - uses: aws-actions/configure-aws-credentials@v4
+        # ...

       - uses: anthropics/claude-plugins-official/plugins/claude-security@COMMIT_SHA # A release's full commit. See "Limits".
         with:
-          anthropic_api_key: ${{ secrets.ANTHROPIC_API_KEY }}
+          use_bedrock: "true"
+          # ...
```

Each section below has the full lines to copy. Keep the action's other inputs. To check the provider after a scan, run `gh run view RUN_ID --log | grep -oE 'ALLOWED: [a-z0-9.-]+:[0-9]+'`. It prints the one host that model requests can reach.

### OIDC subject and IDs

Federation and the cloud providers need these values. The commands print `<subject>`, then `<owner-id>` and `<repo-id>`:

```bash
gh api repos/OWNER/REPO/actions/oidc/customization/sub --jq .sub_claim_prefix
gh api repos/OWNER/REPO --jq '.owner.id, .id'
```

`<subject>` is `repo:<owner>@<owner-id>/<repo>@<repo-id>`, or `repo:<owner>/<repo>` for an older repository without [immutable subject claims](https://docs.github.com/en/actions/reference/security/oidc#immutable-subject-claims). A rename or a transfer can change the form, and the wrong form fails the sign-in. This page assumes GitHub's default subject template.

Bedrock and Foundry match **full subjects**: `<subject>:pull_request`, and `<subject>:ref:refs/heads/<branch>` for each branch of a scheduled or manual scan.
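
A minimal sketch that builds this list. The helper name `full_subjects` and the subject in the example call are made up for illustration:

```bash
# Hypothetical helper: print the full subjects, one per line.
# Arguments: <subject>, then each branch of a scheduled or manual scan.
full_subjects() {
  subject="$1"
  shift
  printf '%s:pull_request\n' "$subject"
  for branch in "$@"; do
    printf '%s:ref:refs/heads/%s\n' "$subject" "$branch"
  done
}

# Made-up owner, repository and IDs.
full_subjects "repo:octo-org@111/demo@222" main
# repo:octo-org@111/demo@222:pull_request
# repo:octo-org@111/demo@222:ref:refs/heads/main
```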

### Setup with workload identity federation

<details>
<summary>Show the steps</summary>

**Set it up** as an organization admin, in the Claude Console ([full guide](https://platform.claude.com/docs/en/manage-claude/wif-providers/github-actions)), with your [OIDC subject and IDs](#oidc-subject-and-ids).

1. Choose a workspace. We recommend a standalone workspace for this job alone, with a monthly spend limit, rather than the shared Default Workspace. Then open **Settings** → **Workload identity** → **Connect workload**.
2. **Issuer:** choose **New provider** → **GitHub Actions**. If that tile reads **Registered**, choose **Registered issuer** instead.
3. **Rule:** make one rule for each repository.
   - **GitHub organization:** the owner. **Organization numeric ID:** `<owner-id>`.
   - **Repository:** the name alone. Never leave it blank: that matches every repository of the owner.
   - **Branch / ref:** empty.
   - **Allowed events:** **Any event**. The default, **Only push**, refuses pull requests.
   - **Advanced match options** → **Subject pattern:** set `<subject>:*`. The Console fills in the form without IDs: replace it if yours differs.
   - **Enable in workspaces:** only that workspace.
   - Leave the token lifetime at 10 minutes, and the scope as it is.
4. **Target:** choose **New account**, and name the service account.
5. **Test:** copy the organization, rule, service account and workspace IDs, and choose **Done**. Skip the workflow that it shows.
6. Save the IDs as the four repository variables below.

**Update the workflow.** Add `id-token: write` to `permissions`. Do not also pass `anthropic_api_key`: a key takes precedence over federation.

```yaml
      - id: claude-security
        uses: anthropics/claude-plugins-official/plugins/claude-security@COMMIT_SHA # A release's full commit. See "Limits".
        with:
          anthropic_organization_id: ${{ vars.ANTHROPIC_ORGANIZATION_ID }}
          anthropic_federation_rule_id: ${{ vars.ANTHROPIC_FEDERATION_RULE_ID }}
          anthropic_service_account_id: ${{ vars.ANTHROPIC_SERVICE_ACCOUNT_ID }}
          anthropic_workspace_id: ${{ vars.ANTHROPIC_WORKSPACE_ID }}
```
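
Step 6 can be done from a terminal. A minimal sketch, assuming the GitHub CLI is signed in with rights to manage the repository's variables; the helper name and its argument order are hypothetical:

```bash
# Hypothetical helper: save the four IDs that the Console's Test step shows.
save_federation_ids() {
  repo="$1" # OWNER/REPO
  gh variable set ANTHROPIC_ORGANIZATION_ID --repo "$repo" --body "$2" &&
    gh variable set ANTHROPIC_FEDERATION_RULE_ID --repo "$repo" --body "$3" &&
    gh variable set ANTHROPIC_SERVICE_ACCOUNT_ID --repo "$repo" --body "$4" &&
    gh variable set ANTHROPIC_WORKSPACE_ID --repo "$repo" --body "$5"
}
```

Run it as `save_federation_ids OWNER/REPO ORGANIZATION_ID RULE_ID SERVICE_ACCOUNT_ID WORKSPACE_ID`.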

</details>

### Setup with a cloud provider

For console details, use "Configure cloud authentication" in the [cloud providers guide](https://code.claude.com/docs/en/github-actions-cloud-providers), and skip its GitHub App. Where that page differs, follow this one.

The account must serve three models:

- Claude Fable 5.2 runs the scan, unless `model` names another model. To start without it, set `model:` to the value of `default_opus_model`.
- Claude Sonnet 5 (`default_sonnet_model`) runs supporting steps and auto mode's [classifier](https://code.claude.com/docs/en/permission-modes#default-classifier-model), which checks the scan's commands. The classifier needs Sonnet 5 even if that input names a 5.5 model.
- Claude Opus 4.8 (`default_opus_model`) is the fallback in a Fable scan, for the classifier too. Without that input, the classifier falls back to an Opus model. Behind a model gateway, set `default_opus_model` to the gateway's name for Claude Opus 4.8.

#### Google Cloud's Agent Platform

<details>
<summary>Show the steps</summary>

**Set it up.**

1. Choose a project. The job's role can call every model and endpoint in it. Enable these `.googleapis.com` APIs: `iam`, `cloudresourcemanager`, `iamcredentials`, `sts`, and `aiplatform`. In Model Garden, enable the three models in your `vertex_region`. [Regional endpoints](https://platform.claude.com/docs/en/build-with-claude/claude-models-on-google-cloud/google-managed#global-multi-region-and-regional-endpoints) serve only older models. For Fable, first accept Google's Advanced AI Safety Addendum, and enable prompt-response sharing with Anthropic.
2. Make sure that the organization policy constraint `constraints/vertexai.allowedPartnerModelFeatures` does not allow `web_search` for the project.
3. Create a Workload Identity Pool with a GitHub provider. Issuer: `https://token.actions.githubusercontent.com`. Map `google.subject=assertion.sub,attribute.repository_id=assertion.repository_id`. In its attribute condition, test `assertion.repository_id` against [`<repo-id>`](#oidc-subject-and-ids).
4. Create a service account. On it, grant `roles/iam.workloadIdentityUser` to `principalSet://iam.googleapis.com/projects/PROJECT_NUMBER/locations/global/workloadIdentityPools/POOL/attribute.repository_id/<repo-id>`.
5. Give the service account the role below, not the guide's `roles/aiplatform.user`, which can also run code in your project.
6. Create the variables `GCP_WORKLOAD_IDENTITY_PROVIDER` (the provider's full resource name) and `GCP_SERVICE_ACCOUNT` (the account's email address).

```bash
gcloud iam roles create claudeSecurityPredict --project=PROJECT_ID \
  --title="Claude Security plugin" --permissions=aiplatform.endpoints.predict --stage=GA
gcloud projects add-iam-policy-binding PROJECT_ID \
  --member="serviceAccount:SERVICE_ACCOUNT_EMAIL" \
  --role="projects/PROJECT_ID/roles/claudeSecurityPredict"
```
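
Steps 3 and 4 can be sketched with `gcloud` too. The helper name and the pool, provider and account names are assumptions; pick your own.

```bash
# Hypothetical helper for steps 3 and 4.
create_github_federation() {
  project_id="$1" project_number="$2" repo_id="$3"
  # Assumed names.
  pool=claude-security provider=github account=claude-security
  email="$account@$project_id.iam.gserviceaccount.com"
  member="principalSet://iam.googleapis.com/projects/$project_number/locations/global/workloadIdentityPools/$pool/attribute.repository_id/$repo_id"

  gcloud iam workload-identity-pools create "$pool" \
    --project="$project_id" --location=global || return 1

  # The condition refuses tokens from every other repository.
  gcloud iam workload-identity-pools providers create-oidc "$provider" \
    --project="$project_id" --location=global --workload-identity-pool="$pool" \
    --issuer-uri=https://token.actions.githubusercontent.com \
    --attribute-mapping=google.subject=assertion.sub,attribute.repository_id=assertion.repository_id \
    --attribute-condition="assertion.repository_id == '$repo_id'" || return 1

  gcloud iam service-accounts create "$account" --project="$project_id" || return 1

  # The grant is on the service account, not on the project.
  gcloud iam service-accounts add-iam-policy-binding "$email" \
    --project="$project_id" --role=roles/iam.workloadIdentityUser --member="$member" || return 1

  # Prints the provider's full resource name, for GCP_WORKLOAD_IDENTITY_PROVIDER.
  gcloud iam workload-identity-pools providers describe "$provider" \
    --project="$project_id" --location=global --workload-identity-pool="$pool" \
    --format='value(name)'
}
```

Run it as `create_github_federation PROJECT_ID PROJECT_NUMBER <repo-id>`, before the role commands, which need the service account.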

**Update the workflow.** Add `id-token: write` to `permissions`.

```yaml
      - uses: google-github-actions/auth@v2
        if: github.event.pull_request.head.repo.full_name == github.repository || !github.event.pull_request
        with:
          workload_identity_provider: ${{ vars.GCP_WORKLOAD_IDENTITY_PROVIDER }}
          service_account: ${{ vars.GCP_SERVICE_ACCOUNT }}

      - id: claude-security
        uses: anthropics/claude-plugins-official/plugins/claude-security@COMMIT_SHA # A release's full commit. See "Limits".
        with:
          use_vertex: "true"
          vertex_project_id: your-project-id
          vertex_region: global
          default_sonnet_model: claude-sonnet-5
          default_opus_model: claude-opus-4-8
```

</details>

#### Amazon Bedrock

<details>
<summary>Show the steps</summary>

**Set it up.**

1. As an AWS admin, submit Anthropic's use case form, and accept each model's offer (`aws bedrock create-foundation-model-agreement`). The job's role cannot. For Fable, first set the data retention mode that AWS's model card names.
2. If the account has no IAM OIDC identity provider for GitHub, create one. Provider URL: `https://token.actions.githubusercontent.com`. Audience: `sts.amazonaws.com`.
3. Create an IAM role for this job alone that trusts that provider. In its trust policy, require these three conditions with `StringEquals`. Each key starts with `token.actions.githubusercontent.com:`.
   - `aud`: `sts.amazonaws.com`.
   - `repository_id`: `<repo-id>`.
   - `sub`: each [full subject](#oidc-subject-and-ids).
4. Give the role only the policy below.
5. Set the role's maximum session duration to 4 hours, or to 6 hours if you use the scheduled sample. A job's temporary AWS credentials stay valid for `role-duration-seconds`, even if the job ends sooner, and a scan that runs longer than that fails. If you change `timeout-minutes`, match `role-duration-seconds` to it, and keep the role's maximum at least as long.
6. Create the variable `AWS_ROLE_TO_ASSUME` with the role's ARN.

```json
{
  "Version": "2012-10-17",
  "Statement": [
    {
      "Effect": "Allow",
      "Action": ["bedrock:InvokeModel", "bedrock:InvokeModelWithResponseStream"],
      "Resource": [
        "arn:aws:bedrock:*:*:inference-profile/us.anthropic.claude-*",
        "arn:aws:bedrock:*:*:inference-profile/global.anthropic.claude-*",
        "arn:aws:bedrock:*::foundation-model/anthropic.claude-*",
        "arn:aws:bedrock:::foundation-model/anthropic.claude-*"
      ]
    }
  ]
}
```
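
Steps 3 and 5 can be sketched as follows. It assumes the standard `aws` partition and one branch for scheduled scans; both helper names are hypothetical.

```bash
# Hypothetical helper: print the trust policy with the three conditions of step 3.
trust_policy() {
  account_id="$1" repo_id="$2" subject="$3" branch="$4"
  host=token.actions.githubusercontent.com
  cat <<EOF
{
  "Version": "2012-10-17",
  "Statement": [
    {
      "Effect": "Allow",
      "Principal": { "Federated": "arn:aws:iam::$account_id:oidc-provider/$host" },
      "Action": "sts:AssumeRoleWithWebIdentity",
      "Condition": {
        "StringEquals": {
          "$host:aud": "sts.amazonaws.com",
          "$host:repository_id": "$repo_id",
          "$host:sub": ["$subject:pull_request", "$subject:ref:refs/heads/$branch"]
        }
      }
    }
  ]
}
EOF
}

# Hypothetical helper: create the role. Its maximum session, in seconds,
# is the longest timeout-minutes times 60 (240 gives 14400, 360 gives 21600).
create_scan_role() {
  role="$1" timeout_minutes="$2"
  shift 2
  aws iam create-role --role-name "$role" \
    --max-session-duration "$((timeout_minutes * 60))" \
    --assume-role-policy-document "$(trust_policy "$@")"
}
```

Run it as `create_scan_role ROLE_NAME 360 ACCOUNT_ID <repo-id> <subject> main`. A token passes the `sub` condition if it equals any one value in the list.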

**Update the workflow.** Add `id-token: write` to `permissions`.

```yaml
      - uses: aws-actions/configure-aws-credentials@v4
        if: github.event.pull_request.head.repo.full_name == github.repository || !github.event.pull_request
        with:
          role-to-assume: ${{ vars.AWS_ROLE_TO_ASSUME }}
          aws-region: us-west-2
          # In the scheduled workflow: 21600.
          role-duration-seconds: 14400

      - id: claude-security
        uses: anthropics/claude-plugins-official/plugins/claude-security@COMMIT_SHA # A release's full commit. See "Limits".
        with:
          use_bedrock: "true"
          default_sonnet_model: us.anthropic.claude-sonnet-5
          default_opus_model: us.anthropic.claude-opus-4-8
```

- For another region, change `aws-region`. If its [prefix](https://code.claude.com/docs/en/amazon-bedrock#cross-region-inference-profile-prefixes) is not `us.`, change the prefix in both model lines and in the policy.
- For application inference profiles, put each ARN in the policy and in its model's line, and set `model: opus`: an ARN in `model` alone is refused.
- A Bedrock API key with an expiry can replace the sign-in step: set `AWS_BEARER_TOKEN_BEDROCK` in `env:` from a secret, and set `aws_region`.

</details>

#### Microsoft Foundry

<details>
<summary>Show the steps</summary>

**Set it up.**

1. Choose a [Foundry resource](https://platform.claude.com/docs/en/build-with-claude/claude-in-microsoft-foundry#provisioning) and project, in a region that serves Claude, such as East US 2. The job's role can call every model in that resource. If nothing else uses its API keys, turn them off (`disableLocalAuth`). Check the resource's name and region: the portal can choose its own values.
2. Deploy the three models under their own names: `claude-fable-5-2`, `claude-sonnet-5`, and `claude-opus-4-8`. Accept the Marketplace terms at the first deployment.
3. Create a Microsoft Entra application for this job alone. With the CLI, also create its service principal (`az ad sp create`). Add one federated credential for each [full subject](#oidc-subject-and-ids). Issuer: `https://token.actions.githubusercontent.com`. Audience: `api://AzureADTokenExchange`.
4. Create the custom role below (`az role definition create`), and assign it to the application on the Foundry resource alone. Do not use the guide's Foundry User, which can also read the resource's API keys.
5. Create the variables `AZURE_CLIENT_ID` and `AZURE_TENANT_ID` with the application's IDs.

```json
{
  "Name": "Claude Security plugin scan",
  "Actions": [],
  "DataActions": ["Microsoft.CognitiveServices/accounts/AIServices/providers/action"],
  "AssignableScopes": ["/subscriptions/SUBSCRIPTION_ID/resourceGroups/RESOURCE_GROUP"]
}
```
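
The federated credentials of step 3 and the role of step 4 can be sketched with the Azure CLI. It assumes that the application and its service principal exist, and that the role above is saved as `role.json`; the file name, the helper names and the credential names are hypothetical.

```bash
# Hypothetical helper: add one federated credential for each full subject.
# The names claude-security-1, -2 and so on are assumptions, and must be new to the application.
add_federated_credentials() {
  app_id="$1"
  shift
  n=0
  for subject in "$@"; do
    n=$((n + 1))
    params="$(printf '{"name":"claude-security-%s","issuer":"%s","subject":"%s","audiences":["%s"]}' \
      "$n" https://token.actions.githubusercontent.com "$subject" api://AzureADTokenExchange)"
    az ad app federated-credential create --id "$app_id" --parameters "$params" || return 1
  done
}

# Hypothetical helper: create the custom role, and assign it on the Foundry resource alone.
assign_scan_role() {
  app_id="$1" resource_id="$2" # The resource's full ID, not its resource group's.
  az role definition create --role-definition @role.json &&
    az role assignment create --assignee "$app_id" \
      --role "Claude Security plugin scan" --scope "$resource_id"
}
```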

**Update the workflow.** Add `id-token: write` to `permissions`.

```yaml
      - uses: azure/login@v2
        if: github.event.pull_request.head.repo.full_name == github.repository || !github.event.pull_request
        with:
          client-id: ${{ vars.AZURE_CLIENT_ID }}
          tenant-id: ${{ vars.AZURE_TENANT_ID }}
          allow-no-subscriptions: true

      - id: claude-security
        uses: anthropics/claude-plugins-official/plugins/claude-security@COMMIT_SHA # A release's full commit. See "Limits".
        with:
          use_foundry: "true"
          foundry_resource: your-resource-name
          default_sonnet_model: claude-sonnet-5
          default_opus_model: claude-opus-4-8
```

</details>

### Setup with a model gateway

<details>
<summary>Show the steps</summary>

**Set it up.** Create one secret, such as `MODEL_GATEWAY_KEY`, with a key that can make model requests and nothing more.

- The gateway must meet Claude Code's [requirements](https://code.claude.com/docs/en/llm-gateway-rollout#gateway-requirements). It must route the models under [Setup with a cloud provider](#setup-with-a-cloud-provider) and the [aliases](https://code.claude.com/docs/en/model-config#model-aliases).
- Use a host name whose DNS your organization controls: the action's relay reaches each of its IPv4 addresses, including private ones. The key is sent only as a bearer token.

**Update the workflow.**

```yaml
      - id: claude-security
        uses: anthropics/claude-plugins-official/plugins/claude-security@COMMIT_SHA # A release's full commit. See "Limits".
        with:
          model_base_url: https://{your-gateway}
          model_auth_token: ${{ secrets.MODEL_GATEWAY_KEY }}
```

For another protocol, add `use_bedrock: "true"` and `aws_region`; or `use_vertex: "true"`, `vertex_project_id` and `vertex_region`; or `use_foundry: "true"`. For Google Cloud, end the URL in `/v1`.
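
Before the first scan, you can check that the gateway takes the key as a bearer token and routes a model. A minimal sketch, assuming the gateway serves the Anthropic Messages format at `/v1/messages` and that `MODEL_GATEWAY_KEY` is set in your shell; the helper name is hypothetical:

```bash
# Hypothetical helper: send a one-token request, and print the HTTP status code.
# Assumes the gateway serves POST /v1/messages.
check_gateway_model() {
  base="$1" model="$2"
  # -H @- reads the header from standard input, so the key stays out of curl's arguments.
  printf 'Authorization: Bearer %s\n' "$MODEL_GATEWAY_KEY" |
    curl -sS -o /dev/null -w '%{http_code}\n' "$base/v1/messages" \
      -H @- -H 'anthropic-version: 2023-06-01' -H 'content-type: application/json' \
      -d "{\"model\":\"$model\",\"max_tokens\":1,\"messages\":[{\"role\":\"user\",\"content\":\"ping\"}]}"
}
```

Run it once for each model, with the gateway's own name for it. A status of 200 shows only that this request went through, not that the gateway meets every requirement.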

</details>

## Advanced

### Choosing the model

Fable is the default, and we recommend it. Sonnet 5.5 and Opus 5.5 also perform well on smaller pull request scans, and can be a worthwhile tradeoff for development speed. Whenever possible, run a final scan on Fable before merging.

Set `model` to an alias or a full name. On a cloud provider, give the full name, or an alias that `default_opus_model` or `default_sonnet_model` maps to a full name. Choose a model that [supports auto mode](https://code.claude.com/docs/en/permission-modes#eliminate-prompts-with-auto-mode). Build `model` only from text chosen by people with write access. The action does not read `ANTHROPIC_MODEL` from `env:`.

### Letting the job run your tests

Agents that check a fix may run your tests in the sandbox, where downloads and services fail and the home folder is hidden.

- Install what the tests need in an earlier step, with the condition under [External branches](#external-branches). Change no tracked file there.
- With the sample's two jobs, only the second runs tests. There, use the condition `(github.event.pull_request.head.repo.full_name == github.repository || !github.event.pull_request) && github.job != 'claude-security'`.
- If auto mode's classifier denies a test command, add a rule, such as `claude_args: --allowedTools "Bash(npm test:*)"`. Claude Code drops some, such as `Bash(npm run:*)`.
- Name more job variables for the tests, such as `NODE_ENV`, in `scan_variables`. Name no secret.
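
The install step's script can check that it changed no tracked file. A minimal sketch, assuming an npm project with a lockfile; the helper name is hypothetical:

```bash
# Hypothetical helper for the install step's run: script.
install_test_dependencies() {
  # Assumed npm project. npm ci installs from the lockfile and does not rewrite it.
  npm ci || return 1
  # Fails if a tracked file differs from the checked-out commit. Untracked files are ignored.
  if ! git diff --quiet HEAD; then
    echo "The install changed tracked files:" >&2
    git diff --name-only HEAD >&2
    return 1
  fi
}
```

`npm ci` installs into `node_modules` in the checkout, not into the home folder that the sandbox hides.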

### Code scanning

To record findings as [code scanning](https://docs.github.com/en/code-security/code-scanning) alerts, add `security-events: write` to `permissions` (and `actions: read` in the scheduled workflow), and these two steps after the action step. An alert can close because a later scan did not report it again. So after some scans whose own records show a gap, these steps get no report. The job's log says why.

```yaml
      - name: Find the report
        id: claude-security-report
        # Runs even when the job fails on findings.
        if: ${{ !cancelled() }}
        run: |
          REPORT="$(cat "$RUNNER_TEMP/claude-security-report-dir" 2>/dev/null || true)"
          echo "sarif=${REPORT:+$REPORT/CLAUDE-SECURITY-RESULTS.sarif}" >> "$GITHUB_OUTPUT"

      - uses: github/codeql-action/upload-sarif@v4
        if: ${{ !cancelled() && steps.claude-security-report.outputs.sarif != '' }}
        with:
          sarif_file: ${{ steps.claude-security-report.outputs.sarif }}
```

### Inputs

| Input | What it does | Default |
| --- | --- | --- |
| `anthropic_organization_id` | Federation: organization ID. | none |
| `anthropic_federation_rule_id` | Federation: rule ID. | none |
| `anthropic_service_account_id` | Federation: service account ID. | none |
| `anthropic_workspace_id` | Federation: workspace ID. | none |
| `anthropic_api_key` | A Claude API key. The action takes no Claude subscription token. | none |
| `use_bedrock` | `true` uses Amazon Bedrock. | `false` |
| `aws_region` | With `use_bedrock`: the region. | the job's `AWS_REGION` |
| `use_vertex` | `true` uses Google Cloud's Agent Platform. | `false` |
| `vertex_project_id` | With `use_vertex`: the project ID. | none |
| `vertex_region` | With `use_vertex`: the region, such as `global`. | none |
| `use_foundry` | `true` uses Microsoft Foundry. | `false` |
| `foundry_resource` | With `use_foundry`: the resource's name. | none |
| `model_base_url` | The HTTPS URL of a model gateway. Without it, a base URL in the job's environment or in a Claude Code settings file can fail the job. | none |
| `model_auth_token` | The gateway's key. A gateway for Google Cloud needs it. With another provider and no key, your provider's credential is sent to the gateway. | none |
| `allowed_bots` | The apps and bots whose events may start a scan, comma-separated. The job fails for any other app. Anyone whose text can make such an app push can steer a scan: name only apps you trust, and never `*`. | none |
| `scan_effort` | The scan's tier: `low`, `medium`, or `high`. | `medium` |
| `change_scan_effort` | `low` or `high`. `high` searches pull requests harder, overrides `scan_effort` there, and costs more. | `low` |
| `model` | The scan's model. | `fable` |
| `model_effort` | The lead session's effort: `low`, `medium`, `high`, `xhigh`, or `max`. | `high` |
| `fast_mode` | `true` turns on [fast mode](https://code.claude.com/docs/en/fast-mode): the same model, faster, at about twice the price per token. The provider, the model (such as Fable 5.2 on the Claude API) and your organization's admin must allow it, or the log warns and the scan runs at standard speed. Behind a model gateway, or on a model that has lost fast mode, it can fail the scan. With the sample's two jobs, `true` also runs the second job's session fast. | `false` |
| `default_sonnet_model` | The full model name behind the alias `sonnet`. | none |
| `default_opus_model` | The full model name behind the alias `opus`. | none |
| `claude_args` | Arguments for Claude Code, added after the action's own. | none |
| `scan_variables` | Names of more job variables for the scan, separated by spaces or line breaks. | none |
| `fail_on` | Which findings fail the job: `confident-high`, `high`, `medium`, `any` or `never`. The [pull request sample](#pull-request-reviews) explains them. | `high` |
| `suggest_patches` | `false` leaves out suggested fixes. `later` leaves them to a second job. | `true` |
| `report` | The first job's output `report`. The job then drafts and posts only the fixes. | none |
| `scheduled_fail_on` | As `fail_on`, for scheduled and manual runs. | follows `fail_on` |
| `scan_drafts` | `true` scans draft pull requests. If GitHub does not confirm that the author has write access, a draft proceeds to the scan anyway, and the job fails if whoever caused the event has no write access. A closed, unmerged pull request from such an author fails the job. | `false` |
| `dangerously_scan_external_branches` | `true` lets the job continue for an external branch. | `false` |
| `scan_agents` | How many scan agents may run at once: a whole number from 1 to 256. | `8` |

### Outputs

- `skipped` is `true` on a run that passes without a verdict, and on every run that receives the `report` input.
- `report` is for the second job, and `receipt` is for the `Receipt` step.
- `$RUNNER_TEMP/claude-security-verdict` holds `key=value` lines: `verdict` (`pass` or `fail`), and the counts of the findings in the verdict: `findings`, `critical`, `high`, `medium` and `low`. `findings=0` alone does not prove a clean scan.
- The report stays on the runner, under `$RUNNER_TEMP/claude-security-out/reports/`. Read its files as data, and run nothing from the `$RUNNER_TEMP/claude-security-*` folders.
- With `suggest_patches: later`, when a finding needs a new fix, an artifact carries the report to the second job. The artifact is kept for one day, and anyone who can read the repository can download it.
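
The sketch below shows one way to read the verdict file as data, in a step after the action. The action's step has the id `claude-security`, as in the pull request sample.

```yaml
- name: Print the verdict
  if: always()
  env:
    SKIPPED: ${{ steps.claude-security.outputs.skipped }}
  run: |
    echo "skipped=$SKIPPED"
    file="$RUNNER_TEMP/claude-security-verdict"
    if [ -f "$file" ]; then
      # Print only well-formed lines. Never `source` or `eval` the file.
      grep -E '^(verdict=(pass|fail)|(findings|critical|high|medium|low)=[0-9]+)$' "$file" \
        || echo "The verdict file has no well-formed lines."
    else
      echo "No verdict file."
    fi
```

Printing `skipped` and `verdict` beside the counts avoids reading `findings=0` as a clean scan.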

### Limits

Rules:

- Pin a release's full commit SHA, never a branch, because the action runs with `sudo`. Nothing warns you of a newer release. The [plugin's page](https://code.claude.com/docs/en/claude-security#scan-pull-requests-in-github-actions) gives the latest commit: put it after the `@` in each workflow.
- Keep unrelated steps and jobs in another workflow: the action changes the runner, and trusts earlier runs of its own workflow. Give every `actions/checkout` step `persist-credentials: false`.
- Do not use `pull_request_target`, `uses: ./...` or `services:`, and start no server in the job.
- In `claude_args`, do not pass `--settings`, and do not allow any git command, the `Skill` tool or any GitHub MCP tool.
- Leave no credential in the checkout, `claude_args` or `model_base_url`. Keep no other secret in a variable whose name begins with `CLAUDE_` or `LC_`.
- The action needs no GitHub App. Install the Claude GitHub App only for another Claude feature: with `id-token: write`, a step outside the scan's sandbox can get that App's token, which can write to the repository.
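
The trigger, checkout and pinning rules above can be sketched as follows. This is a fragment, not a full workflow: permissions and inputs are left out. `FULL_COMMIT_SHA` is a placeholder.

```yaml
on:
  pull_request:                       # Not pull_request_target

jobs:
  claude-security:
    runs-on: ubuntu-24.04             # GitHub-hosted Linux runner
    steps:
      - uses: actions/checkout@v5
        with:
          ref: ${{ github.event.pull_request.head.sha }}
          fetch-depth: 0
          persist-credentials: false  # Keep the job's token out of the checkout's git config
      # Placeholder: use the release's full commit SHA
      - uses: anthropics/claude-plugins-official/plugins/claude-security@FULL_COMMIT_SHA
```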

What to expect:

- The scan runs in a sandbox, with no network, no `sudo` and no access to the job's token. It can spend the model credential but does not hold it. What it reads can leave through a model request or the review.
- A scan loads none of the repository's Claude Code settings, hooks, skills or MCP servers. To keep a deny rule, pass it in `claude_args`, such as `--disallowedTools "Read(./secrets/**)"`. A `Read` rule does not stop every shell command, so keep secrets out of the repository.
- Remote managed settings and policy limits do not reach a scan, and it loads no `CLAUDE.md` file, not even a managed one.
- A review, job summary, code scanning upload or report handed to a second job can show a credential from your code: masking is a model's best effort.
- A clean review does not prove that the code has no vulnerabilities.
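
Because a scan ignores the repository's Claude Code settings, a deny rule has to travel in `claude_args`. A minimal sketch, reusing the example rule above, where `./secrets/` stands for whatever path you want to deny:

```yaml
with:
  # The folded scalar (>-) passes the inner double quotes through unchanged.
  # ./secrets/ is an example path. A Read rule does not stop every shell command.
  claude_args: >-
    --disallowedTools "Read(./secrets/**)"
```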

## Troubleshooting

Check the run's error annotations, the job summary and the failed step's log first. If those give no reason, upload the session's record, `${{ runner.temp }}/claude-execution-output.json`, as an artifact, in a last step under `if: always()`. Do this, or turn on step debug logging, in a private test repository only. The record can hold a credential from your code: do not print it, and delete it after use.
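
A minimal sketch of that last step, for a private test repository only. The path comes from the text above. The artifact name, the one-day retention and the `actions/upload-artifact` version are assumptions.

```yaml
- name: Upload the session record
  if: always()                      # Run even when an earlier step failed
  uses: actions/upload-artifact@v4  # Assumed version
  with:
    name: claude-session-record     # Hypothetical artifact name
    path: ${{ runner.temp }}/claude-execution-output.json
    retention-days: 1               # Keep it briefly: it can hold a credential
    if-no-files-found: warn         # Warn, rather than fail, if there is no record
```

Delete the artifact from the run's page once you have read it, and remove the step.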

### If authentication fails

- If the step "Get the Claude API token" fails, read the reason in the Console's [Authentication events tab](https://platform.claude.com/settings/workload-identity-federation?tab=history). No entry after a 401 usually means a wrong rule ID. `match_subject_prefix` means a wrong subject pattern (see [OIDC subject and IDs](#oidc-subject-and-ids)).
- On Foundry, `AADSTS70025` at `azure/login` means the application has no federated credential. That step's log prints the subject that it sent.

### Other problems

| Symptom | What to do |
| --- | --- |
| A short run after a title or description edit | Nothing, if its summary links to a review: it repeats that review's verdict. |
| The warning `The session changed files that later steps trust, so they were restored: .git/config` | Nothing. Every scan shows it. |
| The scan fails within seconds of its start | Check that the account serves the models: on Foundry, that they are deployed in `foundry_resource`. |
| TLS errors from your own certificate authority | With `sudo`, copy its certificate to `/usr/local/share/ca-certificates/` as a `.crt` file, and run `update-ca-certificates`. |
| The job times out | Raise `timeout-minutes` (at most 360; on [Bedrock](#amazon-bedrock), also raise `role-duration-seconds` and the role's maximum session duration), raise `scan_agents`, lower `scan_effort` or `change_scan_effort`, or set `suggest_patches: false`. |
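
The certificate and timeout fixes in the table can be sketched as the job fragment below, with both steps placed before the action's own step. The repository variable `INTERNAL_CA_PEM` and the file name `internal-ca.crt` are hypothetical. The Bedrock step follows the Amazon Bedrock sample.

```yaml
timeout-minutes: 360                          # The upper limit
steps:
  - name: Trust the internal certificate authority
    if: github.event.pull_request.head.repo.full_name == github.repository || !github.event.pull_request
    env:
      CA_PEM: ${{ vars.INTERNAL_CA_PEM }}     # Hypothetical variable: a PEM certificate
    run: |
      # update-ca-certificates picks up files that end in .crt
      printf '%s\n' "$CA_PEM" | sudo tee /usr/local/share/ca-certificates/internal-ca.crt > /dev/null
      sudo update-ca-certificates
  - name: Get AWS credentials (Bedrock only)
    uses: aws-actions/configure-aws-credentials@v4
    if: github.event.pull_request.head.repo.full_name == github.repository || !github.event.pull_request
    with:
      role-to-assume: ${{ vars.AWS_ROLE_TO_ASSUME }}
      aws-region: us-west-2
      role-duration-seconds: 21600                  # 360 minutes x 60 seconds
```

The role's maximum session duration must be at least `role-duration-seconds`.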
