# Security policy

This plugin is a security tool, so it is held to the standard it applies to other people's code. If you find a vulnerability in the plugin itself, report it.

## Reporting a vulnerability

Report security issues **privately** through Anthropic's responsible disclosure program. See <https://www.anthropic.com/responsible-disclosure-policy> for the current reporting channel and safe-harbor terms.

Do **not** open a public GitHub issue for a security report. In your private report, include as much of the following as you can: the plugin version from `.claude-plugin/plugin.json`, your platform and Claude Code version, reproduction steps, and the impact you believe the issue has.
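
The version and platform details can be collected with a short script. This is a minimal sketch, not part of the plugin. It assumes the manifest has a top-level `version` field and that Claude Code is on your `PATH` as `claude` and answers `--version`. The function names are hypothetical.

```python
import json
import platform
import shutil
import subprocess
from pathlib import Path


def plugin_version(plugin_root):
    """Hypothetical helper: read the version from the plugin manifest."""
    manifest = Path(plugin_root) / ".claude-plugin" / "plugin.json"
    try:
        data = json.loads(manifest.read_text(encoding="utf-8"))
    except (OSError, ValueError):
        return "unknown"  # Manifest is missing, unreadable, or not valid JSON.
    # Assumption: the manifest is an object with a top-level "version" field.
    return str(data.get("version", "unknown"))


def claude_code_version():
    """Hypothetical helper: ask the CLI for its version, if it is installed."""
    exe = shutil.which("claude")  # Assumption: the CLI is named "claude".
    if exe is None:
        return "unknown"
    try:
        # Assumption: --version prints the version to stdout.
        result = subprocess.run(
            [exe, "--version"], capture_output=True, text=True, timeout=30
        )
    except (OSError, subprocess.SubprocessError):
        return "unknown"
    return result.stdout.strip() or "unknown"


def report_skeleton(plugin_root):
    """Hypothetical helper: fill in the versions, leave the rest blank."""
    return "\n".join([
        f"Plugin version: {plugin_version(plugin_root)}",
        f"Platform: {platform.platform()}",
        f"Claude Code version: {claude_code_version()}",
        "Reproduction steps:",
        "Impact:",
    ])


if __name__ == "__main__":
    # Run from the directory that contains .claude-plugin/.
    print(report_skeleton("."))
```

Anything the script cannot determine is reported as `unknown`, so a partial setup still yields a usable starting point. Write the reproduction steps and impact yourself.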

In scope: a vulnerability in the plugin's own code (its scripts, workflow, skills, agent definitions, and hooks).

Out of scope:

- Findings the scan produces about *your* code. The scan is best-effort by design, so a vulnerability it misses there is a quality issue, not a plugin vulnerability.
- The behavior of Claude models themselves, such as jailbreaks or harmful content. The reporting channel above routes those reports too.
- Anything downstream of a hostile repository, per the trust model below.

## Trust model

**The code you scan is trusted.** Scans and fixes run in your Claude Code session, under your permissions, and the plugin adds no isolation layer of its own. The repository's `.git/config`, its `.claude/` settings and hooks, and everything else your session loads from that directory therefore apply as usual. The plugin does not attempt to stop a hostile repository from influencing a scan.
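
To see part of what that trust covers, you can list the repository-controlled configuration before starting a session. This is a minimal sketch, not part of the plugin. It reads files as plain text without invoking `git`, covers only `.git/config` and `.claude/`, and flags an assumed, incomplete set of Git keys that can point at commands or hooks. The names `COMMAND_KEYS` and `repo_config_surface` are hypothetical.

```python
from pathlib import Path

# Assumption: an illustrative, incomplete set of Git config key names
# (lowercased, without their section) that can point at commands or hooks.
COMMAND_KEYS = {"fsmonitor", "hookspath", "sshcommand", "pager", "editor"}


def repo_config_surface(repo_root):
    """Hypothetical helper: list repo-controlled config worth reviewing."""
    root = Path(repo_root)
    found = []

    git_config = root / ".git" / "config"
    if git_config.is_file():
        found.append(".git/config")
        text = git_config.read_text(encoding="utf-8", errors="replace")
        for line in text.splitlines():
            # Line-based heuristic: ignores sections and include directives.
            key = line.split("=", 1)[0].strip().lower()
            if key in COMMAND_KEYS:
                found.append(f".git/config: {line.strip()}")

    claude_dir = root / ".claude"
    if claude_dir.is_dir():
        # List every file under .claude/, relative to the repository root.
        for path in sorted(claude_dir.rglob("*")):
            if path.is_file():
                found.append(path.relative_to(root).as_posix())

    return found


if __name__ == "__main__":
    for entry in repo_config_surface("."):
        print(repr(entry))  # repr() escapes control characters in the output.
```

The output is a reading list for manual review, not a defense. A short or empty result does not show that a repository is safe.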

To work with code you do not fully trust, sandbox the whole session first. We suggest [sandbox-runtime](https://github.com/anthropic-experimental/sandbox-runtime), which enforces filesystem and network restrictions at the OS level without a container; its own README covers how to run Claude Code inside it.

## Supported versions

Security fixes land in the latest released version of the plugin; there are no long-lived support branches. Update to the latest version before reporting.
