# Run a scan in a full-screen view

With `--tui`, the `claude-security` command scans your repository with the Claude Security plugin and shows the progress full screen. When the scan ends, you read the findings in the same view.

## What you need

- The `claude-security` command on Linux or Windows, set up as [README.md](README.md#scan-from-your-shell) describes. It does not run on macOS, and WSL 2 is not supported.
- Node.js 18 or newer on your `PATH`. Use version 22.13 or newer if you can: its permission model is more complete.
- A terminal window of at least 30 columns and 8 rows. At 94 columns or more, the map and the panels show side by side.
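
You can check the Node.js version and the window size before you start. This is a minimal sketch, and it uses only the limits in the list above. The helpers `node_status` and `window_layout` and the words they print are hypothetical: they are not part of `claude-security`. It assumes a version in the form that `node --version` prints, such as `v22.13.0`.

```shell
# Hypothetical helper: rate a Node.js version such as v22.13.0.
node_status() {
  version=${1#v}        # remove the leading "v"
  major=${version%%.*}  # text before the first dot
  rest=${version#*.}
  minor=${rest%%.*}     # text between the first and the second dot
  if [ "$major" -lt 18 ]; then
    echo "too old"
  elif [ "$major" -gt 22 ] || { [ "$major" -eq 22 ] && [ "$minor" -ge 13 ]; }; then
    echo "recommended"
  else
    echo "ok"
  fi
}

# Hypothetical helper: rate a window size, given as columns and then rows.
window_layout() {
  if [ "$1" -lt 30 ] || [ "$2" -lt 8 ]; then
    echo "too small"
  elif [ "$1" -ge 94 ]; then
    echo "side by side"
  else
    echo "narrow"
  fi
}
```

To use them, run `node_status "$(node --version)"` and `window_layout "$(tput cols)" "$(tput lines)"`.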

## Start

**Warning:** On Windows, the scan has no sandbox. Its agents run commands with your access. Read the [trust model](SECURITY.md#trust-model) first.

1. Open a terminal in the repository.
2. Run `claude-security --tui --provider <provider>`, where `<provider>` is `anthropic`, `bedrock`, `vertex` or `foundry`. On Ubuntu 24.04 and newer, add `--sudo`. On Windows, use `--no-sandbox` in place of `--provider <provider>`.
3. Type `y` to accept the time and the token cost. Type `n` to cancel.

To scan only this branch's changes, add `--changes`.
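
The options change with the system. This sketch puts the three forms of step 2 in one place. The helper `start_scan` and the names `linux`, `ubuntu` and `windows` are hypothetical. It assumes a POSIX shell, also on Windows.

```shell
# Hypothetical helper: start_scan <system> [<provider>] [more options]
start_scan() {
  system=$1
  shift
  case $system in
    linux)    # the provider is the next argument
      provider=$1
      shift
      claude-security --tui --provider "$provider" "$@"
      ;;
    ubuntu)   # Ubuntu 24.04 and newer: add --sudo
      provider=$1
      shift
      claude-security --tui --provider "$provider" --sudo "$@"
      ;;
    windows)  # no sandbox: --no-sandbox replaces --provider
      claude-security --tui --no-sandbox "$@"
      ;;
    *)
      echo "unknown system: $system" >&2
      return 2
      ;;
  esac
}
```

For example, `start_scan ubuntu bedrock --changes` runs `claude-security --tui --provider bedrock --sudo --changes`.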

## What you see

A possible flaw moves through three steps:

1. **Lead:** a researcher agent reports a place in the code.
2. **Candidate:** two or three verifier agents vote on it in the Panel stage.
3. **Finding:** the verifiers confirm it, and the report lists it. Findings show when the scan ends.

| Part | What it shows |
| --- | --- |
| Top | The repository, the branch, the sandbox state and the time since the start |
| Stages | Setup, Inventory, Sweep, Research, Panel and Report. The view highlights the current stage. |
| Map | Your code as dots. Each file is a tile, and a longer file has a larger tile. In a very large repository, a tile is a folder. |
| Panels | Agents, components, verifier votes, the scan target and the narration. At the end, the findings show first. |
| Counts | Files and lines read, agents, tokens, leads and candidates, as many as fit |
| Bottom | The status, the last line of the narration and the keys that work now |

| Mark on the map | Meaning |
| --- | --- |
| Faint dots | Code that no agent has read |
| Orange dots | Lines that an agent is reading now |
| Strong dots | Lines that an agent has read |
| Blue dots | Files that an agent is searching now |
| `✻` | An agent |
| `◆` | A lead |
| A ring or a label with an ID | A candidate |
| A colored label | An orange label with a `C` number is a confirmed candidate. A label with an `F` number is a finding, and its color shows the severity: red is critical, orange is high, yellow is medium, blue is low. |

## Keys

| Key | Action |
| --- | --- |
| `↑` `↓` or `k` `j` | Choose a finding, or scroll |
| `Page Up`, `Page Down` | Move up or down one page. `Space` moves down. |
| `Home`, `End` | Go to the first or the last row |
| `Enter` | Read the chosen finding, after the scan ends |
| `Tab`, `Shift+Tab` | Show the next or the previous panel (`Shift+Tab`: Linux only) |
| `l` | Show the narration: a log of what the scan does |
| `m` | Show only the map |
| `?` | Show the keys and the map legend |
| `Esc` | Close the finding, the log, the map or the help. Press it again to see the first panel. |
| `Ctrl+L` | Draw the screen again |
| `Ctrl+Z` | Go to the shell (Linux only). The scan can pause until you type `fg`. |
| `q`, `Ctrl+C` | Quit |

## Quit

**Warning:** You cannot resume a stopped scan, and it usually has no report. If you press `Ctrl+C` two times, the scan stops.

- **While the scan runs:** press `q`. The view asks you to confirm. Press `y` to stop the scan, or `n` to continue.
- **After the scan ends:** press `q` to close the view.

The command then prints a summary and the paths of the report files.

- **Exit code 0:** the scan is complete, or it had nothing to scan. Findings do not change this code.
- **Exit code 1:** the scan is not complete.
- **Exit code 2:** no scan started.
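
A script can use the exit code to tell these cases apart. This is a minimal sketch. The helper `scan_and_report` and its messages are hypothetical.

```shell
# Hypothetical helper: run the scan, explain its exit code, and return that code.
scan_and_report() {
  code=0
  # No pipe and no redirect here: the view needs the terminal.
  claude-security --tui "$@" || code=$?
  case $code in
    0) echo "Scan complete, or nothing to scan" ;;
    1) echo "Scan not complete" ;;
    2) echo "No scan started" ;;
    *) echo "Unexpected exit code: $code" ;;  # a code that this page does not list
  esac
  return "$code"
}
```

For example, run `scan_and_report --provider anthropic`. Exit code 0 does not mean that the repository has no flaws: read the report files to see the findings.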

## Options

By default, the view uses dark colors. If your terminal has a light background, add `--light`.

| Option or variable | Effect |
| --- | --- |
| `--light`, `--dark` | Uses light or dark colors. With neither, the view is light only if `COLORFGBG` names a light background. |
| `--nerd-fonts` | Shows icons. Your terminal must use a Nerd Font. |
| `CLAUDE_SECURITY_REDUCED_MOTION=1` | Shows less motion |
| `NO_COLOR=1` | Shows no color |
| `FORCE_COLOR=1`, `2` or `3` | Uses 16 colors, 256 colors or full color |
| `LC_ALL=C` | Uses only ASCII characters |

With 16 colors or no color, the view uses the colors of your terminal, and `--light` and `--dark` do nothing.
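
Options go after the command, and variables go before it. This sketch shows two possible combinations from the table. The helpers `scan_plain` and `scan_rich` are hypothetical, and it assumes a POSIX shell.

```shell
# Hypothetical helper for a basic terminal: no color, ASCII only, less motion.
# --light and --dark do nothing with no color, so it does not pass them.
scan_plain() {
  NO_COLOR=1 LC_ALL=C CLAUDE_SECURITY_REDUCED_MOTION=1 \
    claude-security --tui "$@"
}

# Hypothetical helper for a light, full-color terminal that uses a Nerd Font.
scan_rich() {
  FORCE_COLOR=3 claude-security --tui --light --nerd-fonts "$@"
}
```

For example, run `scan_plain --provider vertex`. A variable that you set before a command applies only to that command, so your shell keeps its own settings.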

## If something looks wrong

| Sign | Cause | What to do |
| --- | --- | --- |
| "The full-screen view is off", then lines of text | Node.js is missing or too old, the plugin's path has a `*`, or the view stopped on an error | The scan continues, and one `Ctrl+C` now stops it. Before the next scan, check `node --version` and the plugin's path. |
| Lines of text, with no message | Output goes to a pipe or a file; input comes from a pipe or a file (with `--yes`); `TERM` is `dumb`; or, on Linux, `TERM` is not set | Use no pipe and no redirect. On Linux, run `export TERM=xterm-256color`. |
| A dark view in a light terminal | Dark is the default | Add `--light`. |
| No map | The window is small, or the connection to the terminal is slow ("slow link: less motion") | Press `m`. |
| Boxes or question marks in place of icons | The font has no such icons | Remove `--nerd-fonts`, or set `LC_ALL=C`. |
| A finding's title is "Not shown: the report can still hold credential values" | The step that removes credentials did not complete | Do not share the report files. Remove each password, key and token first. |
| Other text shows on top of the view | Another program wrote to the terminal | Press `Ctrl+L`. |
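
If you see lines of text and no view, you can test some causes from the first two rows of the table. This is a sketch, and it can differ from the checks that the command makes. The helper `check_view` and its messages are hypothetical. It does not check the Node.js version, so also run `node --version`.

```shell
# Hypothetical helper: check_view <plugin path>. Prints one line for each cause found.
check_view() {
  plugin_path=$1
  command -v node >/dev/null 2>&1 || echo "Node.js is missing"
  case $plugin_path in
    *'*'*) echo "The plugin's path has a *" ;;  # the quoted * is a literal star
  esac
  # -t tests if a file descriptor is a terminal: 1 is output, 0 is input.
  [ -t 1 ] || echo "Output is not a terminal"
  [ -t 0 ] || echo "Input is not a terminal"
  case ${TERM:-} in
    dumb | '') echo "TERM is dumb or not set" ;;
  esac
}
```

Run it in the same terminal as the scan, and put the path in single quotes so that the shell does not expand a `*`. No output means that it found none of these causes.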
