# Stage 3: Configuration Interaction Audit

This is stage 3 of the attack-surface-analysis pipeline; the rules in SKILL.md bind here. Audit the target's runtime configuration options (config file and CLI) for two kinds of dangerous combination: two or more options that together implicitly disable or bypass a security-relevant feature, and logically inconsistent options that are accepted without error yet silently disable functionality or leave the attack surface reachable. Findings are exclusively joint effects the developer did not intend. Derive candidate combinations from the code's own structure instead of enumerating tuples, prove every finding with a recorded trace, and propose fixes that reject inconsistent configurations at load. This is not a bug-hunting stage; individual vulnerabilities found along the way are a byproduct, not the goal. Never reach out to the internet for any reason.

A single misconfigured option is an operator error. A pair of individually reasonable options that together silently disables enforcement is a product defect: no operator can be expected to know the cross-product of every option against every other.

A self-describing disable switch is of no interest, alone or in any combination: its effect is the documented intent. The target is the implicit interaction the developer did not intend, such as two enabled features where one makes the other unusable while leaving its code reachable, or implicitly disables a security-sensitive part of it.

The combination space over N options is exponential, but joint effects arise where the code connects option values; the residue of interactions that the code does not connect directly is bounded in Scope and limits. Never enumerate option tuples. Derive every candidate combination from the code: from the guard conditions at security enforcement points, and from the places where option values meet. That turns the analysis from exponential in option count into linear in enforcement points and code connections.
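
A rough count makes the difference concrete. The symbols other than $N$ are introduced here for illustration: $E$ enforcement points, $G_e$ the options in the guard of point $e$, $c_o$ the value classes of option $o$, and $C$ code connections. The bound assumes boolean options for blind enumeration, at most $k$ options per guard, and at most $c$ value classes per option.

$$
\text{blind enumeration: } 2^{N}
\qquad
\text{derived from code: } \sum_{e=1}^{E} \prod_{o \in G_e} c_o + C \;\le\; E\,c^{k} + C
$$

With made-up sizes $N = 200$, $E = 30$, $c = 3$, $k = 3$, blind enumeration faces $2^{200} \approx 1.6 \times 10^{60}$ assignments, while the guards need at most $30 \cdot 3^{3} = 810$ evaluations plus one review per connection. The bound is linear in $E$ and $C$ only while $k$ and $c$ stay small.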

## The two finding classes

1. **Implicit disabling combinations**: an assignment of two or more options, none of them a self-describing disable switch for the affected feature, under which a security-relevant feature does not run, runs vacuously (the check executes but is made trivially true), or is bypassed by an alternate path. A finding requires a minimal disabling set of size two or more: no single option's value alone produces the effect. An undocumented single-option disable is outside the audit's scope, but flag it to the user as a byproduct.
2. **Inconsistent combinations**: an assignment that the code requires to be excluded but the program accepts without error, warning, or documented description. The consequence is one of three: an enabled feature is made unusable while its code stays reachable, attack surface that the combination implies is off remains reachable, or two mutually exclusive features leave an undefined winner.

A combination whose joint effect the developer anticipated is not a finding, whatever the effect: if configuration validation rejects it, the program warns about it at startup, or the documentation describes the joint effect, record it as known and move on. Known combinations prove coverage; they do not appear among findings.
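
The rules above can be read as one ordered decision. This is a minimal sketch: the `Candidate` fields, the `triage` helper, and the returned labels are hypothetical names, and the order of the checks is one reasonable reading of the two classes.

```python
from dataclasses import dataclass


@dataclass(frozen=True)
class Candidate:  # hypothetical record; field names are illustrative
    minimal_size: int              # options in the minimal set behind the effect
    disables_security: bool        # enforcement skipped, vacuous, or bypassed
    code_requires_exclusion: bool  # the code cannot honor this assignment
    uses_disable_switch: bool = False  # self-describing switch for the feature
    rejected: bool = False
    warned: bool = False
    documented: bool = False


def triage(c: Candidate) -> str:
    if c.uses_disable_switch:
        return "out of scope"
    if c.minimal_size < 2:
        # Only an undocumented single-option disable is flagged to the user.
        if c.disables_security and not c.documented:
            return "byproduct"
        return "out of scope"
    if c.rejected or c.warned or c.documented:
        return "known"  # counts as coverage, never as a finding
    if c.disables_security:
        return "class 1 candidate"  # checked first: class 1 takes precedence
    if c.code_requires_exclusion:
        return "class 2 candidate"
    return "out of scope"
```

The labels say "candidate" because nothing becomes a finding before proof and adversarial validation.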

## Procedure

### 1. Record the pin and inventory the runtime configuration

- Record the pin that your starting instructions give; every claim is relative to it.
- Consume the stage-2 handoff when one exists: compare its pin with yours before using anything else in it. Its authentication boundary locations and recorded enforcement points seed step 2's inventory. Verify each against the code before use; they are leads, never substitutes for the inventory.
- Scope: options read at runtime from a configuration file or CLI flags. Where another source (an environment variable, a runtime command) writes the same internal variable, record it as a precedence source for that variable.
- Enumerate options from parser ground truth: option registries, config-file parsers, CLI flag tables. Documentation is a source of intent claims, never the inventory.
- Normalize to internal state variables: aliases, negated forms, and deprecated names often map several user-facing options onto one internal flag. Interactions happen between internal variables; reports map back to user-facing names.
- Record per option: user-facing names, internal variable, type, default value, validation applied, and read sites.
- Record the resolution order: precedence across sources, last-write-wins rules, includes, conditional configuration blocks, reload semantics. Every path by which a security-relevant setting is silently overridden by a later or higher-precedence source is an interaction site.
- Record doc-vs-code mismatches immediately: undocumented options, options accepted but never read, wrong documented defaults.
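
Normalizing names and replaying the resolution order can be sketched as follows. The option names, the alias table, and the precedence order are all hypothetical, and the sketch assumes boolean options and last-write-wins resolution; the real table and order come from the target's parser.

```python
# Hypothetical alias table: user-facing name -> (internal variable, negated?).
ALIASES = {
    "verify-peer": ("verify_peer", False),
    "no-verify-peer": ("verify_peer", True),  # negated form
    "tls-lenient": ("verify_peer", True),     # deprecated name
}
# Assumed precedence, lowest to highest.
PRECEDENCE = ["default", "file", "env", "cli"]


def resolve(layers):
    """Return the final state and every override of an operator-set value."""
    state, overrides = {}, []
    for source in PRECEDENCE:
        for name, raw in layers.get(source, []):
            variable, negated = ALIASES[name]
            value = (not raw) if negated else raw
            if variable in state:
                old_value, old_source = state[variable]
                # Replacing a default is normal; replacing an operator's
                # explicit value with a different one is an interaction site.
                if old_source != "default" and old_value != value:
                    overrides.append((variable, old_source, source))
            state[variable] = (value, source)  # last write wins
    return state, overrides


state, overrides = resolve({
    "default": [("verify-peer", True)],
    "file": [("verify-peer", True)],
    "env": [("tls-lenient", True)],
})
```

The file and the environment use different names here, so the override is visible only after both map onto the internal variable `verify_peer`.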

### 2. Inventory security enforcement points

List the mechanisms: authentication, authorization, transport security and certificate verification, cryptographic parameter selection, sandboxes and privilege dropping, input validation and strictness modes, resource and rate limits, audit logging. For each, record its enforcement points (the code locations where the check actually executes) and the protected handlers or resources the check guards. This list defines "security-relevant feature" for the audit: a feature is in scope because its enforcement point is, not because an option's name sounds like security.
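
One possible shape for the inventory is sketched here; the record type, file locations, and handler names are hypothetical placeholders. Indexing by protected resource makes it easy to see which checks guard the same handler.

```python
from collections import defaultdict
from dataclasses import dataclass


@dataclass(frozen=True)
class EnforcementPoint:  # hypothetical record
    mechanism: str
    location: str        # file:line where the check actually executes
    protects: frozenset  # handlers or resources behind the check


# Placeholder entries, not taken from any real target.
POINTS = [
    EnforcementPoint("authentication", "auth.c:120",
                     frozenset({"admin_handler", "upload_handler"})),
    EnforcementPoint("rate limit", "limits.c:48",
                     frozenset({"upload_handler"})),
]


def guards_by_resource(points):
    """Map each protected resource to the locations of the checks guarding it."""
    index = defaultdict(list)
    for point in points:
        for resource in point.protects:
            index[resource].append(point.location)
    return dict(index)
```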

### 3. Bound the analysis

- Classify options by read site, never by name: an option is security-relevant if its internal variable can influence an enforcement point, by appearing in a guard on the enforcement path, gating initialization the enforcement depends on, or feeding data the enforcement consumes. Options named debug, compat, legacy, performance, or test frequently classify as security-relevant by this test. Record the rationale per option, and the exclusions.
- Build the interaction map. Two options are connected only where the code connects them: a predicate referencing both; a normalization write where one option's value rewrites another's (a frequent source of interactions: every later read of the rewritten option sees the overridden value, with nothing marking the override); a read site of one reachable only under a value of the other; a shared enforcement point or protected resource; or one logical setting writable from multiple sources through precedence.
- Only connected combinations are analyzed; record each connection with the connecting code. Escalate from pairs to triples only when a pair analysis exposes a third option term in the same guard, never by blind enumeration.
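
Both halves of this step are small graph problems once the code has been read. In this sketch every option, node, and location name is hypothetical, and the influence edges and connection sites are assumed to have been extracted from the code by hand.

```python
from collections import defaultdict
from itertools import combinations

# Hypothetical inputs. An edge (a, b) means "a can influence b".
OPTIONS = {"strict_tls", "legacy_clients", "perf_cache", "tls_log_color"}
ENFORCEMENT = {"verify_cert", "check_auth"}
INFLUENCES = [
    ("strict_tls", "verify_cert"),    # appears in the guard
    ("legacy_clients", "strict_tls"), # normalization write
    ("perf_cache", "session_store"),  # gates initialization
    ("session_store", "check_auth"),
    ("tls_log_color", "logger"),      # never reaches enforcement
]
SITES = [  # (location, kind of connection, options that meet there)
    ("config.c:88", "normalization", {"legacy_clients", "strict_tls"}),
    ("auth.c:40", "predicate", {"legacy_clients", "perf_cache", "strict_tls"}),
]


def security_relevant(options, influences, enforcement):
    """Walk backward from enforcement points; names play no part."""
    feeds = defaultdict(set)
    for source, target in influences:
        feeds[target].add(source)
    seen, stack = set(), list(enforcement)
    while stack:
        for source in feeds[stack.pop()]:
            if source not in seen:
                seen.add(source)
                stack.append(source)
    return seen & options


def interaction_map(sites):
    """Return connected pairs with their citations, and same-guard triples."""
    pairs, triples = defaultdict(list), set()
    for location, kind, options in sites:
        for pair in combinations(sorted(options), 2):
            pairs[pair].append((kind, location))
        if kind == "predicate":  # escalate only within a single guard
            triples.update(combinations(sorted(options), 3))
    return dict(pairs), triples
```

On these inputs `perf_cache` classifies as security-relevant and `tls_log_color` does not, the opposite of what their names suggest.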

### 4. Find disabling combinations (backward from enforcement)

For each enforcement point, extract the condition under which enforcement runs. Apply the resolution order and normalization writes, but express the condition over operator-set option values: the operator sets the pre-normalization values and reasons about those. Reduce non-boolean options to security-distinct value classes (enum value classes; numeric boundary and sentinel values such as zero, unlimited, or empty). The resulting truth table is small, because real guards reference few options, so evaluate it exhaustively.

Every assignment where enforcement does not run or runs vacuously is a candidate. Screen out assignments involving a self-describing disable switch for the feature and combinations whose joint effect is known (rejected, warned, or documented), then compute each survivor's minimal disabling set.

Finally, check the inverse route: option-gated paths that reach the same protected handlers or resources without traversing the enforcement point at all. These bypasses never appear in the point's own guard, so enumerate the paths that reach the protected resource, and check the pattern list below.
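
The truth-table evaluation for one enforcement point can be sketched as follows. The options, the normalization write, and the guard are hypothetical, and the sketch assumes one definition of minimality: a disabling set is a set of changes from the defaults, and it is minimal when no proper subset also disables enforcement. Screening of known combinations is left out for brevity.

```python
from itertools import product

# Hypothetical options; the first value class listed is the default.
DOMAINS = {
    "handshake": ["full", "short"],
    "session_resume": [False, True],
    "legacy_clients": [False, True],
    "skip_peer_check": [False, True],
}
DISABLE_SWITCHES = {"skip_peer_check"}  # self-describing, screened out


def normalize(config):
    """Hypothetical loader write: session_resume rewrites handshake."""
    config = dict(config)
    if config["session_resume"]:
        config["handshake"] = "short"
    return config


def enforces(config):
    """Hypothetical guard, evaluated on post-normalization values."""
    if config["skip_peer_check"]:
        return False
    return not (config["legacy_clients"] and config["handshake"] == "short")


def minimal_disabling_sets():
    names = list(DOMAINS)
    disabling = []
    for values in product(*DOMAINS.values()):  # operator-set values
        config = dict(zip(names, values))
        changes = frozenset(
            (name, value) for name, value in config.items()
            if value != DOMAINS[name][0]
        )
        if any(name in DISABLE_SWITCHES for name, _ in changes):
            continue
        if not enforces(normalize(config)):
            disabling.append(changes)
    # Keep a set only if none of its proper subsets also disables enforcement.
    return [s for s in disabling if not any(t < s for t in disabling)]
```

Two minimal pairs survive: `legacy_clients` with `handshake=short`, and `legacy_clients` with `session_resume`. The second never appears in the guard's text; it shows up only because the table ranges over operator-set values and runs them through normalization.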

### 5. Find inconsistent combinations (declared vs required)

- Collect the declared constraints: what configuration validation actually rejects, plus documented dependencies and exclusions.
- Collect the required constraints from code: a path guarded by one option uses state initialized only under another; a feature routes through a subsystem another option disables; code turned off by one option remains reachable because dispatch is controlled by another.
- Findings are the gap: assignments the code requires excluded but the program accepts with no error, warning, or documented description. Classify each by its traced consequence: security feature implicitly disabled (report under class 1), an enabled feature made unusable with its code still reachable, attack surface left reachable, or an undefined winner between mutually exclusive features.
- A combination rejected, warned about, or documented is known: record it as covered and move on.
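
The comparison can be sketched by writing each constraint as a forbidden partial assignment. The option names and consequences are hypothetical, and the sketch assumes a required exclusion counts as known only when a single declared rule covers all of it.

```python
# Hypothetical constraints: each key is a forbidden set of (option, value).
REQUIRED = {
    frozenset({("revocation_check", True), ("offline_mode", True)}):
        "security feature implicitly disabled",
    frozenset({("admin_api", False), ("compat_routes", True)}):
        "attack surface left reachable",
}
# Rejected, warned about, or documented.
DECLARED = [
    frozenset({("revocation_check", True), ("offline_mode", True)}),
    # Narrower than the required exclusion: it needs a third option as well.
    frozenset({("admin_api", False), ("compat_routes", True), ("debug", True)}),
]


def compare(required, declared):
    """Split required exclusions into known combinations and gaps."""
    known, gaps = {}, {}
    for forbidden, consequence in required.items():
        # A rule with a subset of the terms matches every assignment
        # that the required exclusion matches.
        covered = any(rule <= forbidden for rule in declared)
        (known if covered else gaps)[forbidden] = consequence
    return known, gaps
```

The subset direction matters: the second declared rule mentions the same two options but fires only when `debug` is also set, so the pair on its own is still accepted silently and stays in the gap.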

### 6. Prove every finding

- Never assert a joint effect from option names, docs, or configuration intent. Per finding, record: the exact option names and values with their source layer; the connecting code verbatim with file:line; the trace from configuration load through normalization to the decision point showing the effect; proof, from the loader's and validator's code, that the configuration is accepted without error, warning, or documented description; and the minimal change from the default configuration that realizes it.
- If a trace cannot be completed, the candidate is unproven: keep it out of every claim and count, and list it separately with what blocked the trace.
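
A minimal sketch of the completeness rule, with hypothetical field names standing in for the five evidence items. It checks only that each item is present, not that its content is correct.

```python
# Hypothetical field names, one per required evidence item.
EVIDENCE_FIELDS = (
    "options",           # names and values with their source layer
    "connecting_code",   # verbatim, with file:line
    "trace",             # load -> normalization -> decision point
    "acceptance_proof",  # no error, warning, or documented description
    "minimal_change",    # smallest change from the default configuration
)


def partition(candidates):
    """Separate complete records from unproven ones."""
    complete, unproven = [], []
    for candidate in candidates:
        missing = [f for f in EVIDENCE_FIELDS if not candidate.get(f)]
        if missing:
            # Listed separately and kept out of every claim and count.
            unproven.append({
                "id": candidate["id"],
                "missing": missing,
                "blocker": candidate.get("blocker", "not recorded"),
            })
        else:
            complete.append(candidate)
    return complete, unproven
```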

### 7. Validate adversarially

Every finding in both classes goes to a clean agent ("Adversarial validation: the clean agent" in SKILL.md). Give it the exact option names and values, the claimed joint effect, and the affected enforcement point; never give it your trace or notes. Only confirmed findings enter the report and the counts; refuted and unresolved items are recorded separately. Byproducts flagged to the user (an undocumented single-option disable, a likely vulnerability) go to a clean agent too.
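
One way to keep the brief clean is to build it from an allowlist. This is a sketch with hypothetical field names; SKILL.md remains the authority on the validation protocol.

```python
# Hypothetical field names: only these four finding fields reach the clean agent,
# along with the SKILL.md path and the checkout path.
BRIEF_FIELDS = ("id", "options", "claimed_effect", "enforcement_point")


def brief(finding, skill_path, checkout_path):
    """Copy the allowed fields; trace, notes, and anything else stay behind."""
    allowed = {field: finding[field] for field in BRIEF_FIELDS}
    return {"skill_path": skill_path, "checkout_path": checkout_path, **allowed}


def split_by_verdict(findings):
    """Return (counted, recorded separately)."""
    counted, separate = [], []
    for finding in findings:
        # Only confirmed findings are counted.
        verdict = finding.get("verdict")
        (counted if verdict == "confirmed" else separate).append(finding)
    return counted, separate
```

An allowlist fails safe: a field added to the evidence record later is withheld from the agent by default.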

### 8. Design fixes

In preference order: reject the inconsistent combination at configuration load with a clear error; fix normalization ordering so a security option cannot be silently rewritten; make a dependency explicit, so enabling one option requires the other, with a logged notice. Prefer rejection over silent correction: a silently corrected configuration is itself a surprise to the operator.

Fixes must not change behavior for any valid configuration. A fix that rejects a previously accepted configuration is a compatibility break: write it all the same, and mark it in the report as a break for the user to weigh.

Deliver each fix as a patch file under this stage's fixes/, reported as unverified. A fix for a finding that is not confirmed takes the prefix that SKILL.md gives and is counted nowhere. The user's checkout is never edited.
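
The preferred fix, rejection at load, can be sketched on a model of a loader, together with a comparison that separates compatibility breaks from behavior changes. The options, the loader, and `ConfigError` are hypothetical; the example assumes `legacy_clients` with a short handshake skips peer verification.

```python
from itertools import product

# Hypothetical options; the first value listed is the default.
DOMAINS = {
    "handshake": ["full", "short"],
    "session_resume": [False, True],
    "legacy_clients": [False, True],
}


class ConfigError(ValueError):
    """Hypothetical load-time error."""


def load_original(raw):
    config = {name: values[0] for name, values in DOMAINS.items()}
    config.update(raw)
    if config["session_resume"]:
        config["handshake"] = "short"  # normalization write
    return config


def load_fixed(raw):
    config = load_original(raw)
    # Checking after normalization catches both routes to a short handshake.
    if config["legacy_clients"] and config["handshake"] == "short":
        cause = "session_resume" if config["session_resume"] else "handshake=short"
        raise ConfigError(
            f"legacy_clients with {cause} skips peer verification; unset one"
        )
    return config


def compare_loaders():
    """Return (newly rejected inputs, accepted inputs whose result changed)."""
    rejected, changed = [], []
    for values in product(*DOMAINS.values()):
        raw = dict(zip(DOMAINS, values))
        try:
            if load_fixed(raw) != load_original(raw):
                changed.append(raw)
        except ConfigError:
            rejected.append(raw)
    return rejected, changed
```

The newly rejected inputs are the compatibility break to mark in the report; the changed list should be empty. The error names the option the operator actually set, not only the internal value it produced.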

### 9. Measure the result

Report numbers, not adjectives: options inventoried and the security-relevant subset; enforcement points analyzed out of the total found; interaction-map connections, pairs, and triples analyzed; known combinations recorded as covered; findings per class and consequence, each with minimal-set size. Rank findings by exposure of the affected mechanism and by distance from the default configuration (fewer changes means likelier deployed).
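
A minimal sketch of the ranking, assuming exposure is the primary key and distance from the defaults breaks ties. The exposure tiers and field names are hypothetical; use whatever tiers the target's exposure analysis supports.

```python
# Assumed tiers; a lower number means more exposed.
EXPOSURE_RANK = {
    "unauthenticated remote": 0,
    "authenticated remote": 1,
    "local": 2,
}


def distance(config, defaults):
    """Count the options whose value differs from the default."""
    return sum(1 for name, value in config.items() if defaults[name] != value)


def rank(findings, defaults):
    """Most exposed first; within a tier, fewest changes first."""
    return sorted(
        findings,
        key=lambda f: (EXPOSURE_RANK[f["exposure"]],
                       distance(f["config"], defaults)),
    )
```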

### 10. Give the report

Write this stage's findings/ and inventory.md in the layout that SKILL.md gives, and give its report as your final message; the report stands alone. This is the last stage; it writes no handoff, and its report closes the pipeline.

## Interaction patterns to check

- Fallback downgrade: a strict option paired with a compat or legacy option whose path skips the strict check.
- Master-switch shadowing: a broad "off" switch silently neuters a narrow "on" option that the operator believes is active. When the master switch is documented to have that reach, the combination is known; when it is not, report under class 2.
- Normalization override: configuration-loading code where one option's value rewrites another's.
- Precedence override: one internal variable writable from two sources; one source silently wins.
- Mode crossover: debug, test, or maintenance options that weaken enforcement when combined with normal serving options.
- Split enforcement: a check configured on one entry path while another option opens a second path to the same handlers without it.
- Limit bypass: a limit enforced on the primary path while another option enables an alternate path without it.
- Feature collision: two independently enabled features where initialization or resource choices of one make the other unusable or unverified while its code stays reachable.
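
Split enforcement and limit bypass share one test, the inverse route of step 4: look for a path to the protected resource that avoids the enforcement point, and collect the options that open it. In this sketch the node and option names are hypothetical, and each edge is assumed to be gated only by options that must be enabled (no negated or contradictory gates).

```python
# Hypothetical dispatch graph: (from, to, options that must be enabled).
EDGES = [
    ("http_listener", "check_auth", frozenset()),
    ("check_auth", "admin_handler", frozenset()),
    ("http_listener", "status_proxy", frozenset({"status_page"})),
    ("status_proxy", "admin_handler", frozenset({"proxy_internal"})),
]


def bypass_paths(edges, entry, point, resource):
    """Enumerate cycle-free paths from entry to resource that avoid point."""
    found = []

    def walk(node, path, gates):
        if node == resource:
            found.append((path, gates))
            return
        for source, target, gate in edges:
            if source == node and target != point and target not in path:
                walk(target, path + [target], gates | gate)

    walk(entry, [entry], frozenset())
    return found
```

Here the only bypass runs through `status_proxy` and needs both `status_page` and `proxy_internal`, neither of which appears in the guard of `check_auth`. Each returned gate set is a candidate that still needs a trace.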

## Scope and limits

- The audit covers combinations connected in code. Interactions mediated purely through data values and shared state, with no shared predicate, initialization, or enforcement point, are caught only when the influence reaches an enforcement point; name that residue in the results rather than papering over it.
- This audit covers runtime configuration (config file and CLI), not compile-time configuration.
- Stage 1 covers what the default configuration reaches; this audit covers how non-default combinations interact. The stages compose: once the user has applied an opt-in gate from stage 1, the option that it adds is a dependency for a later run of this audit to validate.
- Severity of any individual bug found along the way is not the point; flag it and keep the audit's focus on combinations.

## Pause and ask the user when

- A combination might be a deliberate escape hatch (test, migration, or recovery modes): nothing documents the joint effect, but it might still be intended. Ask before reporting it as a finding.
- The security-relevant set or a single guard exceeds what is exhaustively enumerable: ask which mechanisms to prioritize, by exposure, never alphabetically.
- A combination looks exploitable in deployed software: flag it immediately, treat the details as sensitive, and leave all reporting (coordinated disclosure included) to the user.
- You are about to contact upstream, file a report, or publish anything externally: STOP, the user does this.

## Done when

- [ ] The pin from the starting instructions recorded with the results.
- [ ] Runtime option inventory from parser ground truth, normalized to internal variables, with defaults, read sites, and the resolution order; doc-vs-code mismatches listed.
- [ ] Enforcement points and their protected handlers or resources recorded for every security mechanism in scope.
- [ ] Security-relevant subset classified by read site with per-option rationale; exclusions recorded.
- [ ] Interaction map recorded; every connection cites the connecting code.
- [ ] Every in-scope enforcement point has its guard extracted over operator-set values and truth-table evaluated; known combinations screened out; minimal disabling sets computed; alternate paths to its protected resources checked.
- [ ] Declared-vs-required constraint comparison recorded; every accepted gap classified by traced consequence; known combinations recorded as covered.
- [ ] Every finding carries the full evidence record; unproven candidates excluded from all counts and listed separately.
- [ ] Each finding has a proposed fix that changes no behavior for valid configurations, or one marked in the report as a compatibility break.
- [ ] Results measured in numbers: inventory counts, enforcement points, connections, pairs and triples, known combinations covered, findings by class and consequence.
- [ ] Every finding confirmed by a clean agent; refuted and unresolved items recorded separately and excluded from all counts.
- [ ] findings/ and inventory.md written in the layout that SKILL.md gives, on local disk only, and the report given as the final message.
- [ ] No network access occurred.
- [ ] Nothing was published, reported or sent to anyone on the user's behalf.
