# Stage 1: Default Attack Surface Reduction

This is stage 1 of the attack-surface-analysis pipeline; the rules in SKILL.md apply here. Find code that is reachable in the default configuration but unused by any default functionality, prove the reachability with a code trace, gate it with zero change to default behavior, write the regression suite that tests the gates, and measure the reduction. No part of the target is built or run. This is not a bug-hunting stage: individual vulnerabilities found along the way are a byproduct, not the goal. Never access the internet for any reason.

A vulnerability report removes one bug. A reachability gate puts every bug in the gated code, including those not yet found, out of an attacker's reach. The highest-leverage target is complex code that can move from pre-authentication to post-authentication reachability, or from 0-click to 1-click.

Heavily audited, high-quality codebases still ship default-reachable code that nothing in a default install uses; assume the target does, regardless of its reputation.

## The reachability axes

Classify every candidate along all four:

1. **Authentication**: can an unauthenticated attacker reach this code? Much code is meant to be reachable pre-authentication; the goal is to find the code whose pre-authentication reachability the developer did not intend, and to move it to post-authentication.
2. **Interaction**: 0-click -> 1-click. Does reaching it require any victim action?
3. **Configuration gating**: reachable in the default configuration -> reachable only behind an explicit opt-in -> compiled out. Reachability must track explicit configuration intent in both directions. Code that is not explicitly enabled must not be reachable, and the enablement check must run before any parsing of attacker input. Code that the shipped default configuration turns on but that default functionality does not use should move behind an explicit opt-in. If the component has no configuration option to gate it, adding one (defaulting to off) is part of the fix.
4. **Protocol session state depth**: reachable at the first message -> only after negotiation -> only in a deep, established session. Each state transition the attacker must legitimately drive shrinks the attack surface that is reachable without following the protocol's intended state machine. Treat this as the weakest of the four: state machines can often be driven cheaply, so prefer the other axes when available. It remains useful for ordering checks inside a pre-auth attack surface.

Moving complex code one step along any axis is the goal; making it unreachable entirely is better.
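One way to keep the classification consistent is to treat each axis as an ordered scale. A minimal sketch, assuming hypothetical type and member names (`Reachability`, `movement`, and the four enums are illustrative, not part of the pipeline):

```python
from dataclasses import dataclass, fields, replace
from enum import IntEnum


# All names are hypothetical. On every axis, a higher value is harder to reach.
class Auth(IntEnum):
    PRE = 0
    POST = 1


class Interaction(IntEnum):
    ZERO_CLICK = 0
    ONE_CLICK = 1


class Config(IntEnum):
    DEFAULT = 0
    OPT_IN = 1
    COMPILED_OUT = 2


class Depth(IntEnum):
    FIRST_MESSAGE = 0
    NEGOTIATED = 1
    ESTABLISHED = 2


@dataclass(frozen=True)
class Reachability:
    auth: Auth
    interaction: Interaction
    config: Config
    depth: Depth


def movement(before: Reachability, after: Reachability) -> list[str]:
    """List the axes a gate tightens; reject a gate that loosens any axis."""
    moves = []
    for axis in fields(Reachability):
        old, new = getattr(before, axis.name), getattr(after, axis.name)
        if new < old:
            raise ValueError(f"gate loosens {axis.name}")
        if new > old:
            moves.append(f"{axis.name}: {old.name} -> {new.name}")
    return moves


before = Reachability(Auth.PRE, Interaction.ZERO_CLICK, Config.DEFAULT, Depth.FIRST_MESSAGE)
after = replace(before, config=Config.OPT_IN)
print(movement(before, after))  # ['config: DEFAULT -> OPT_IN']
```

An empty list means the gate moved the candidate along no axis.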

## Procedure

### 1. Establish the baseline

This stage receives no handoff.

- The target's code is the local checkout named in your starting instructions; fetch no code.
- Record the pin that your starting instructions give; every reachability claim is relative to it.
- Determine, from the code that sets the defaults, what the DEFAULT configuration actually enables. Do not trust changelogs or docs: "not enabled by default" in a changelog is a statement of configuration intent, not of reachability.
- Inventory the entry points: network listeners and their pre-auth message handlers, entry files, exposed endpoints, and any bundled tools.
- Inventory, by reading, what a default install actually uses. The gap between "reachable by default" and "used by default" is the candidate set.
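The gap between the two inventories can be read as a set difference. A minimal sketch, assuming hypothetical component names in place of a real target's inventories:

```python
# Hypothetical inventories; the real ones come from reading the checkout.
reachable_by_default = {"login", "feed", "legacy_rpc", "installer_ui", "debug_endpoint"}
used_by_default = {"login", "feed", "cron_worker"}

# Candidates: reachable from an entry point, but unused by default functionality.
candidates = sorted(reachable_by_default - used_by_default)
print(candidates)  # ['debug_endpoint', 'installer_ui', 'legacy_rpc']
```

The difference runs one way only: `cron_worker` is used but not reachable from an entry point, so it is not a candidate.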

### 2. Find candidates

Look for code reachable in the default configuration but unused by any default functionality. Patterns to check:

- **Parse-before-check**: input is parsed or verified before the code checks whether that input type is enabled in configuration. If parsing comes first, everything the parser touches is attack surface even when the feature is off.
- **Experimental or complex code reachable without explicit enablement**, especially cryptographic parsing and verification of attacker-supplied material.
- **Legacy client protocols** that ship enabled but that no default workflow uses.
- **Wrong-mode code**: code for a mode the install is not in, such as multi-tenant signup and activation paths on a single-tenant install, or installer and setup UI still reachable after installation.
- **Redundant authentication channels**: alternate login or credential mechanisms that default functionality never exercises.
- **Enumeration paths**, especially several routes to the same identity or metadata.
- **Administrative and diagnostic conveniences** reachable by default, such as debug endpoints and in-application file editors.
- **Fingerprinting emitters**: version strings and metadata the application volunteers.
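Parse-before-check is easy to miss because both orderings reject the disabled input. A toy sketch, assuming a hypothetical message handler, a hypothetical `ENABLED_TYPES` setting, and `json.loads` standing in for a complex parser:

```python
import json

# Hypothetical default configuration: only "ping" messages are enabled.
ENABLED_TYPES = frozenset({"ping"})
parser_calls: list[bytes] = []  # records every body that reaches the parser


def parse_body(body: bytes) -> dict:
    """Stand-in for a complex parser of attacker-supplied bytes."""
    parser_calls.append(body)
    return json.loads(body)


def handle_parse_first(msg_type: str, body: bytes) -> str:
    parsed = parse_body(body)  # runs even when msg_type is disabled
    if msg_type not in ENABLED_TYPES:
        return "rejected"
    return f"handled {len(parsed)} fields"


def handle_check_first(msg_type: str, body: bytes) -> str:
    if msg_type not in ENABLED_TYPES:  # runs before the body is touched
        return "rejected"
    parsed = parse_body(body)
    return f"handled {len(parsed)} fields"


print(handle_parse_first("experimental", b"{}"), len(parser_calls))  # rejected 1
parser_calls.clear()
print(handle_check_first("experimental", b"{}"), len(parser_calls))  # rejected 0
```

On this input the two handlers give the same response; only the order of calls in the code shows that the first one exposes the parser.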

Prioritize candidates by code complexity times exposure: pre-auth 0-click parsing code first.
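A minimal sketch of that ordering, assuming lines of code as a rough proxy for complexity; the weights, field names, and sample candidates are hypothetical:

```python
from dataclasses import dataclass


@dataclass(frozen=True)
class Candidate:
    name: str
    loc: int
    parses_input: bool
    pre_auth: bool
    zero_click: bool


def rank_key(c: Candidate) -> tuple[bool, int]:
    """Sort key: pre-auth 0-click parsers first, then complexity times exposure."""
    # Assumption: the multipliers are arbitrary illustrative weights.
    complexity = c.loc * (2 if c.parses_input else 1)
    exposure = (4 if c.pre_auth else 1) * (2 if c.zero_click else 1)
    top_tier = c.pre_auth and c.zero_click and c.parses_input
    return (top_tier, complexity * exposure)


# Hypothetical candidates.
candidates = [
    Candidate("file_editor", 9000, parses_input=False, pre_auth=False, zero_click=True),
    Candidate("version_banner", 20, parses_input=False, pre_auth=True, zero_click=True),
    Candidate("cert_parser", 800, parses_input=True, pre_auth=True, zero_click=True),
]
ranked = [c.name for c in sorted(candidates, key=rank_key, reverse=True)]
print(ranked)  # ['cert_parser', 'file_editor', 'version_banner']
```

The separate tier keeps a large post-authentication component from outranking a smaller pre-auth parser on size alone.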

### 3. Prove reachability

- Never assert reachability from file names, docs, or configuration intent. Trace the actual code path from the entry point to the candidate code and record it. Confirm ordering facts (parse before check) in the code before claiming them.
- For each candidate, record the entry point, the authentication required, the interaction required, the code path, and the lines of code (LoC) that become reachable. Keep these records under findings/, named for the candidate's id, so every claim can be checked against a trace.
- If you cannot complete a trace, mark the candidate unproven and keep it out of every claim and count; name in the report what blocked the trace.
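The record and the proven/unproven split can be sketched as follows. The field names, ids, and paths are hypothetical; SKILL.md gives the actual layout of findings/.

```python
from dataclasses import dataclass
from typing import Optional


# Hypothetical record shape, ids, and paths.
@dataclass(frozen=True)
class Trace:
    candidate_id: str
    entry_point: str
    auth_required: bool
    interaction_required: bool
    path: tuple[str, ...]  # ordered "file:function" hops from the entry point
    reachable_loc: int
    blocked_by: Optional[str] = None  # what stopped the trace, if anything

    @property
    def proven(self) -> bool:
        """True only for a non-empty path that nothing blocked."""
        return bool(self.path) and self.blocked_by is None


traces = [
    Trace("c1", "tcp listener", False, False, ("net.c:on_message", "rpc.c:parse"), 300),
    Trace("c2", "http route", False, False, ("router.c:dispatch",), 0,
          blocked_by="handler table filled at runtime"),
]

proven = [t.candidate_id for t in traces if t.proven]
unproven = {t.candidate_id: t.blocked_by for t in traces if not t.proven}
print(proven)    # ['c1']
print(unproven)  # {'c2': 'handler table filled at runtime'}
```

A partial path stays on record, but it does not make the candidate proven.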

### 4. Design gates with zero change to default behavior

The hard requirement: a fresh default install behaves identically with every gate applied. You are maintaining the developer's original intent while reducing what is reachable.

- Where the bug is ordering, fix the ordering itself: check whether the type is enabled by configuration before any parsing or verification.
- Otherwise use the platform's smallest native always-on mechanisms: an existing option, a new option that defaults to off where the component has none, a build flag, a server rule. Resist custom frameworks; the smaller the gate, the easier it is to review and adopt.
- If a gate changes behavior for some non-default configuration, PAUSE and ask the user before including it. A gate that refuses any input accepted today counts as such a gate when any one of three conditions holds: a default install also uses the handler for that input; no option lets the input through again; or the target's own files name an older client that sent it. Deliver such a gate's patch with a `waiting-` name.
- Adversarially review every gate patch before it goes to validation: it is new code and can introduce new bugs, including memory-safety bugs.
- Deliver each gate as a patch file under this stage's gates/; the user's checkout is never edited.
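The `waiting-` rule can be sketched as a predicate over the inputs a gate refuses. The type, field, and patch names are hypothetical, and the sketch assumes `waiting-` is a file name prefix:

```python
from dataclasses import dataclass


# Hypothetical names: one record per input accepted today and refused by the gate.
@dataclass(frozen=True)
class RefusedInput:
    handler_used_by_default: bool
    option_lets_it_through: bool
    older_client_named: bool


def must_wait(refused: list[RefusedInput], other_non_default_change: bool = False) -> bool:
    """True when the gate needs the user's decision before it is included."""
    return other_non_default_change or any(
        r.handler_used_by_default or not r.option_lets_it_through or r.older_client_named
        for r in refused
    )


def patch_name(stem: str, waiting: bool) -> str:
    # Assumption: "waiting-" is prepended to the file name.
    prefix = "waiting-" if waiting else ""
    return f"{prefix}{stem}.patch"


opt_in = [RefusedInput(False, True, False)]     # an option restores the input
no_option = [RefusedInput(False, False, False)]  # nothing restores the input
print(patch_name("gate-a", must_wait(opt_in)))     # gate-a.patch
print(patch_name("gate-b", must_wait(no_option)))  # waiting-gate-b.patch
```

One refused input that meets one condition is enough to hold the whole gate.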

### 5. Write the regression suite

- Write a regression test suite covering all basic functionality of a default install (front end, login, content creation and editing, feeds, search, API writes, and whatever else the target's defaults offer). It is meant to pass on the ungated default install before any gate is applied; that baseline is what "passes unchanged" is measured against.
- The suite is meant to pass unchanged with every gate applied. A gate that, by your reading, would break any check is not a zero-behavior-change gate; rework or drop it.
- Run nothing. Deliver the suite as regression.patch in this stage's directory: one patch that adds its files under a new folder, attack-surface-regression/, with a README on how to run it on the ungated install and then with the gates applied. Report every gate as unverified until the user has run it.
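"Passes unchanged" amounts to a comparison of the user's two runs. A minimal sketch, assuming each run is reduced to a check-name-to-pass mapping; the function, check names, and values are hypothetical placeholders, not results:

```python
def compare_runs(baseline: dict[str, bool], gated: dict[str, bool]) -> list[str]:
    """List every reason the gated run does not pass unchanged."""
    problems = []
    for check in sorted(baseline.keys() | gated.keys()):
        if check not in baseline or check not in gated:
            problems.append(f"{check}: present in only one run")
        elif not baseline[check]:
            problems.append(f"{check}: fails on the ungated baseline")
        elif not gated[check]:
            problems.append(f"{check}: fails with the gates applied")
    return problems


# Hypothetical placeholder inputs; only the user's runs produce real values.
baseline = {"login": True, "feed": True, "search": True}
gated = {"login": True, "feed": True, "search": False}
print(compare_runs(baseline, gated))  # ['search: fails with the gates applied']
```

A check that already fails on the baseline is listed separately, because it says nothing about the gates.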

### 6. Validate adversarially

Every proven candidate, and every gate's zero-behavior-change claim, goes to a clean agent ("Adversarial validation: the clean agent" in SKILL.md).

- Give it the claim and its coordinates, never your trace or notes.
- For a gate's zero-behavior-change claim, the clean agent also receives the gate patch and regression.patch, because the claim cannot be checked without them; it still sees none of your reasoning. A claim that covers every gate is sent with every gate's patch.
- Finish regression.patch before you send a gate's claim; if it changes afterwards, the report says what changed.
- Only confirmed candidates enter the report and the counts; refuted and unresolved items are recorded separately.
- A gate whose claim is refuted is dropped or reworked. Either way, its patch file gets a `refuted-` name, and the report names it as not to be applied. A reworked gate is a new patch file, and its claim goes to a fresh clean agent.
- A gate left unresolved is delivered with an `unresolved-` name and counted nowhere.
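What the clean agent receives, and what each verdict does to a gate, can be sketched as two small functions. The function names and sample values are hypothetical; `waiting-`, `unresolved-` or `refuted-` starts the name of a gate patch that is counted nowhere:

```python
from enum import Enum


class Verdict(Enum):
    CONFIRMED = "confirmed"
    REFUTED = "refuted"
    UNRESOLVED = "unresolved"


def clean_agent_inputs(
    claim: str, coordinates: str, gate_patches: tuple[str, ...] = ()
) -> list[str]:
    """Hypothetical helper. It takes no trace or notes, so it cannot pass them on."""
    inputs = [claim, coordinates]
    if gate_patches:  # a gate claim also needs its patches and the suite
        inputs += [*gate_patches, "regression.patch"]
    return inputs


def disposition(patch: str, verdict: Verdict) -> tuple[str, bool]:
    """Hypothetical helper: return (delivered file name, whether the gate is counted)."""
    if verdict is Verdict.CONFIRMED:
        # A gate with a waiting- name is counted nowhere.
        return patch, not patch.startswith("waiting-")
    # refuted- or unresolved- starts the file name.
    return f"{verdict.value}-{patch}", False


print(disposition("gate-a.patch", Verdict.CONFIRMED))  # ('gate-a.patch', True)
print(disposition("gate-b.patch", Verdict.REFUTED))    # ('refuted-gate-b.patch', False)
```

A confirmed gate is counted unless its patch has a `waiting-` name, and it is still reported as unverified until the user has run the suite.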

### 7. Measure the result

Report numbers, not adjectives:

- LoC that the gates would make unreachable, counted by reading (absolute and as % of core LoC). Record what you counted as "core"; the percentage is meaningless without it.
- Entry points that the gates would close, out of the total.
- Per-candidate axis movement (for example pre-authentication to post-authentication, 0-click to 1-click, default-reachable to explicit opt-in, first-message to deep-session, or unreachable).
- What the regression suite covers, by functionality, and that it has not been run.
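Candidates can share code, so summing per-candidate LoC may count a line twice. A minimal sketch that counts distinct lines instead, assuming hypothetical file names, line ranges, and core size, and assuming every span lies inside "core":

```python
def distinct_lines(spans: list[tuple[str, int, int]]) -> int:
    """Count distinct (file, line) pairs over inclusive line ranges."""
    return len({(path, n) for path, start, end in spans for n in range(start, end + 1)})


# Hypothetical spans from confirmed candidates; the two rpc.c ranges overlap.
gated_spans = [("rpc.c", 1, 300), ("rpc.c", 250, 400), ("setup.c", 1, 100)]
core_loc = 10_000  # assumption: LoC under the recorded definition of "core"

unreachable = distinct_lines(gated_spans)
summary = f"{unreachable} LoC, {100 * unreachable / core_loc:.1f}% of core"
print(summary)  # 500 LoC, 5.0% of core
```

Adding the three ranges directly would give 551, overstating the reduction by the 51 shared lines.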

### 8. Prepare the patches

- Give a concrete patch, not only advice.
- Say in the report that a rewrite of a gate, by the user or a maintainer, is new code again and needs the same review.
- STOP before you publish or report anything. Upstream contact, vulnerability reports, and public patches are sent by the user, not by you. Leave the gate patches under this stage's gates/ for the user; your report is the writeup.

### 9. Write the handoff and give the report

- Write this stage's findings/ and inventory.md in the layout that SKILL.md gives, and give the stage's report as your final message: the pin; the stage's scope; measurements in numbers; confirmed candidates with their axis movement; the gates, each marked unverified; and, listed separately, the unproven, unresolved, and refuted items.
- Write handoff.md for stage 2 per the specification in SKILL.md: the pin, the entry points, what the default configuration actually enables, the confirmed candidates one line each with their axis movement, the gates, regression.patch, summary numbers, and open items.

## Scope and limits

- This method covers the DEFAULT configuration's attack surface. Non-default but insecure configurations are also routinely exploited; gating the default attack surface does not address those.
- This stage gates what the default configuration reaches; it does not produce the reachability inventory. Stage 2 produces the configuration-independent map of the code reachable pre-authentication, 0-click, or before a required protocol state transition, including code that is used, intended, and cannot be gated. The two compose: stage 2 marks unintended-early findings that are reachable in the default configuration and unused by default functionality as candidates for gating here.
- Severity of individual bugs found in candidate code is not the point: even a low-severity bug in experimental code underscores that such code should not be reachable without explicit enablement.
- Track every code path across the whole codebase; that scale does not relax the standard, and every claim still needs a recorded trace.

## Pause and ask the user when

- A reachability trace cannot be completed but the candidate ranks high on complexity times exposure.
- A gate cannot avoid changing behavior for some non-default configuration: ask whether the user is aware of the tradeoff.
- You find a likely vulnerability mid-audit: flag it immediately, treat the details as sensitive, and leave all reporting (coordinated disclosure included) to the user.
- You are about to contact upstream, file a report, or publish anything externally: STOP, the user does this.

## Done when

- [ ] The pin from the starting instructions is recorded with the results.
- [ ] Every claimed candidate has a recorded reachability trace from a named entry point; unproven candidates are excluded from all counts and listed separately.
- [ ] Every proven candidate is classified on all four reachability axes.
- [ ] Each gate fixes an ordering itself, or uses the platform's smallest native always-on mechanism; none brings a framework of its own.
- [ ] A regression suite covering all basic default functionality is delivered as regression.patch, with how to run it, and every gate is reported as unverified.
- [ ] Results are measured: LoC that the gates would make unreachable (absolute and % of core, with "core" defined), entry points that they would close out of the total, and per-candidate axis movement.
- [ ] Every reported candidate and gate claim is confirmed by a clean agent; refuted and unresolved items are recorded separately and excluded from all counts.
- [ ] findings/, inventory.md, and handoff.md are written in the layout that SKILL.md gives, on local disk only, and the report is given as the final message.
- [ ] No network access occurred.
- [ ] Gate patches are drafted and adversarially reviewed.
- [ ] Nothing was published, reported, or sent to anyone on the user's behalf.
