# Stage 2: Early Reachability Audit

This is stage 2 of the attack-surface-analysis pipeline; the rules in SKILL.md bind here. Map the sensitive and complex code paths that are reachable pre-authentication, 0-click, or before the protocol state transition that should gate them, regardless of the configuration required. Recover the authentication boundary and the protocol state machine from the code, compare the implemented message ordering against the required one, prove every reachability claim with a recorded trace, and produce a ranked audit inventory separating intended early reachability from unintended. This is not a bug-hunting stage; individual vulnerabilities found along the way are a byproduct, not the goal. Never reach out to the internet for any reason.

A bug's consequence is set less by the bug than by where it sits. The same defect is critical in a handler an unauthenticated attacker drives with one unsolicited message, and minor in code reachable only by an authenticated peer deep in an established session. This audit maps every sensitive or complex code path reachable before authentication, without victim interaction, or before the protocol state transition that should gate it. It then records which of those paths the developer put there deliberately and which are reachable early by accident.

Reachability is computed regardless of configuration. The operator, not the attacker, chooses the configuration, and deployments in the field run every variant, so every configuration-gated branch is treated as takeable; the options a path requires are recorded as metadata, never used to prune. The output is a ranked audit inventory and its findings, with proven traces, not gates or patches. Much of what the audit maps is code that is used, must stay early-reachable, and can only be audited, not moved; the inventory says where that audit effort goes first.

## The three boundaries

A path reachable before a boundary is early against that boundary. Classify every path by the boundaries it is early against:

1. **Authentication**: the code point where the peer's identity is established under the program's own model: the first successful credential check, key verification, or session validation. Pre-authentication code is everything executable on a path from input acceptance to that point, including the authentication code itself. A path is pre-authentication when some execution reaches it before any mechanism has succeeded; the attacker chooses the mechanism, or engages none. A mechanism satisfiable without a secret (anonymous, null, or "none" authentication) does not cross the boundary; code behind only such a mechanism is pre-authentication. Where configuration decides whether the boundary exists at all (authentication optional or off by default), record the boundary as configuration-created and report measurements under two configurations: the default, and the boundary-maximizing one, which enables the strongest authentication the program supports.
2. **Interaction**: code that runs on receipt of attacker-controlled input with no action by the victim. For a network daemon every remote path is 0-click; this boundary differentiates client and agent software, where message receipt, auto-decoded media, previews, and background sync run parsers without the victim opening anything.
3. **Protocol state**: the protocol permits a message type only after a transition (version agreed, keys exchanged, channel opened, session bound), but the implementation processes it earlier. The required ordering comes from the protocol's written definition when one exists: label it spec-verified when checked against a copy of the text inside the target (the network rule permits no documentation fetches, and nothing outside the target is read), and spec-recalled when quoted from knowledge with no such copy. With no written definition, derive the ordering from the code's own declared intent (state enums, assertions, comments, the handling of the symmetric peer) and label it code-reconstructed; where neither source exists, the message type is unconstrained. Record which source was used; recalled and reconstructed requirements are weaker evidence, and the record says so.
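
A minimal sketch of the three tests, to pin down the "some execution" quantifier and the secretless-mechanism rule. The `Execution` record, the `early_against` function, and the integer state ranks are hypothetical, and a linear state order is an assumption; the audit applies this logic by reading code, not by running it.

```python
from dataclasses import dataclass

# Mechanisms satisfiable without a secret do not cross the boundary.
SECRETLESS = frozenset({"anonymous", "null", "none"})


@dataclass(frozen=True)
class Execution:
    """One traced execution that reaches the path (hypothetical record)."""
    mechanisms_passed: frozenset  # mechanisms that succeeded before the path ran
    victim_acted: bool            # True if the victim had to do something first
    state_rank: int               # position in an assumed linear state order


def early_against(executions, required_rank):
    """Return the boundaries the path is early against.

    One execution is enough for each boundary. required_rank is None when
    the message type is unconstrained.
    """
    early = set()
    for ex in executions:
        if not (ex.mechanisms_passed - SECRETLESS):
            early.add("authentication")
        if not ex.victim_acted:
            early.add("interaction")
        if required_rank is not None and ex.state_rank < required_rank:
            early.add("protocol-state")
    return early


# Hypothetical handler reachable after a password login and also after "none".
traces = [
    Execution(frozenset({"password"}), victim_acted=False, state_rank=2),
    Execution(frozenset({"none"}), victim_acted=False, state_rank=2),
]
boundaries = early_against(traces, required_rank=2)
```

The password trace does not rescue this handler: the "none" trace alone makes it pre-authentication, because the attacker picks the mechanism.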

All three boundaries yield inventory: sensitive or complex code that sits early, ranked for audit attention. Findings are the subset where early reachability is wrong, defined once here: items classified unintended-early on any boundary (step 6); state-ordering gaps (step 4), where input is processed before the transition that is supposed to gate it, an enforcement gap in its own right; and boundary bookkeeping defects met along the way, such as a mechanism that authenticates without recording the crossing, or state shared across connections before identity is established. Gating transitions are often cheap for an attacker to drive; that makes a gap more reachable, not less of a gap. A defect fitting no named shape is recorded under its own description, never forced into one.
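
The definition can be sketched as three independent conditions. The dictionary keys, the `finding_reasons` function, and the sample items are hypothetical; the sketch assumes each defect is stored as a free-text description so that unnamed shapes survive unchanged.

```python
def finding_reasons(item):
    """Return why an inventory item is a finding; empty means inventory only.

    The keys are hypothetical. The three conditions are independent, so an
    intended-early item is still a finding when it has an ordering gap.
    """
    reasons = []
    if item["intent"] == "unintended-early":
        reasons.append("unintended-early")
    if item.get("ordering_gap"):
        reasons.append("state-ordering gap: " + item["ordering_gap"])
    if item.get("bookkeeping_defect"):
        reasons.append("bookkeeping defect: " + item["bookkeeping_defect"])
    return reasons


# Hypothetical items: both must run early, but only one is wrong.
credential_parser = {"intent": "intended-early"}
hello_handler = {"intent": "intended-early", "ordering_gap": "repeated hello"}
```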

## What counts as sensitive and complex

A path enters the inventory when it is sensitive, complex, or both, and early against any boundary. Record sensitivity and complexity as evidence, not impressions.

A path is **sensitive** when what it does makes a defect there high-consequence: parsing or decoding of attacker-controlled input (protocol messages, certificates, compressed payloads, file formats); cryptographic operations on attacker-supplied material; memory allocation or indexing driven by attacker-controlled lengths and counts; credential handling and the authentication decision itself; session or connection state mutation that persists across messages; privilege operations, process creation, or filesystem access influenced by the input; execution inside the most privileged process rather than a sandboxed or privilege-separated child. Record which of these properties each path has, with the code that shows it.

A path is **complex** by measures, not adjectives: lines of code reachable on the path; cyclomatic complexity of its functions; count of message or record types accepted at the dispatch point; nesting depth and count of length or count fields in the formats parsed; allocation, free, and pointer arithmetic sites on the path in memory-unsafe languages; state variables written before the boundary. Record the numbers per item.
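
A worked example of counting by reading, on a hypothetical parser for a hypothetical count-prefixed record format. It assumes the McCabe convention of decision points plus one; conventions differ on whether each boolean operator counts as a decision, so the record names the one used.

```python
def parse_records(buf):
    """Parse a hypothetical format: [count] then count x ([length][payload])."""
    if not buf:                              # decision 1
        raise ValueError("empty message")
    count, pos, records = buf[0], 1, []      # count field, attacker-controlled
    for _ in range(count):                   # decision 2
        if pos >= len(buf):                  # decision 3
            raise ValueError("missing length byte")
        length = buf[pos]                    # length field, attacker-controlled
        if pos + 1 + length > len(buf):      # decision 4
            raise ValueError("payload overruns the buffer")
        records.append(buf[pos + 1:pos + 1 + length])
        pos += 1 + length
    return records


# Numbers a reader would record for this function (hypothetical keys).
measures = {
    "cyclomatic": 4 + 1,          # four decision points plus one
    "length_or_count_fields": 2,  # count and length
    "allocation_sites": None,     # n/a: memory-safe language
}
```

The same function is also sensitive on two properties: it parses attacker-controlled input, and it indexes by an attacker-controlled length.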

## Procedure

### 1. Record the pin and fix the reachability rule

- Record the pin that your starting instructions give; every reachability claim is relative to it.
- Consume the stage-1 handoff when one exists: compare its pin with yours before using anything else in it. Its entry points are leads, not inventory: stage 1 inventoried what the default configuration exposes, while this stage's rule is configuration-independent. Re-verify every inherited entry point against the code, and extend the list to entry points that exist only under some configuration.
- Fix the rule for the whole audit: a configuration-gated branch is takeable. Record per path the options that must be set to reach it; a default is never grounds to prune. The recorded option set must be simultaneously acceptable to the program: a path whose required options the program rejects in combination is unproven, not inventory. Include compile-time optional code when any shipped or supported build enables it, recording the build variant the same way.
- Inventory the entry points: network listeners and their message handlers, IPC endpoints, inputs processed automatically on arrival, and, for client or agent software, the paths that run on receipt without victim action. Include entry points that exist only under some configuration, such as a listener an option starts.
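
A minimal sketch of the reachability rule. The option names, build names, rejected combination, and `config_status` function are hypothetical; the sketch assumes the rejected combinations have been read out of the target's configuration validation code.

```python
# Hypothetical: option sets the target refuses to start with.
REJECTED_COMBINATIONS = [frozenset({"strict_crypto", "legacy_ciphers"})]
# Hypothetical: build variants that some shipped or supported build enables.
SUPPORTED_VARIANTS = {"base", "with_compression"}


def config_status(required_options, build_variant="base"):
    """Decide whether a path's configuration requirements can be met.

    Default values are deliberately not an input: a default never prunes.
    """
    if build_variant not in SUPPORTED_VARIANTS:
        return "excluded"  # no shipped or supported build contains the code
    required = frozenset(required_options)
    if any(combo <= required for combo in REJECTED_COMBINATIONS):
        return "unproven"  # the program rejects these options together
    return "takeable"
```

Each of the two conflicting options is takeable alone; only a path that needs both at once drops to unproven.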

### 2. Recover the boundaries from the code

- Locate the authentication decisions: the exact code locations where an unauthenticated peer becomes authenticated, one per mechanism, recorded with file:line.
- Recover the implemented state machine: the state variables, the dispatch structure, and the guards that consult state. Record states, transitions, and which handlers run in which states, from the code and not from documentation. State is often implicit, held in scattered variables rather than an enum; record the variables and their write sites rather than inventing a clean automaton.
- Record the required ordering per message type: the earliest state in which the protocol permits processing it, with the spec section or the intent source it was reconstructed from. Use only the sources named under boundary 3, never the dispatch guards under test: a missing guard must not erase the requirement it fails to enforce. Where no written definition exists and the code declares no intent, record the message type as unconstrained rather than inventing a requirement.
- For client or agent targets, record which input paths run with zero victim interaction, with the receiving code.
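
One way to picture recovery of an implicit state machine: treat each combination of written flags as a state and follow the write sites. The message names, flags, and `handler_states` function are hypothetical, and the sketch assumes flags are only set, never cleared, and that each handler's write succeeds.

```python
from collections import deque

# Hypothetical transcription from the dispatch code:
# message -> (flags its guard checks, flags its handler writes)
HANDLERS = {
    "HELLO": (set(), {"hello_seen"}),
    "KEX": ({"hello_seen"}, {"keys_ready"}),
    "AUTH": ({"keys_ready"}, {"authenticated"}),
    "OPEN_CHANNEL": ({"keys_ready"}, {"channel_open"}),
}


def handler_states(handlers):
    """Map each message to the reachable flag combinations it runs in."""
    start = frozenset()
    seen, queue = {start}, deque([start])
    runs_in = {message: set() for message in handlers}
    while queue:
        state = queue.popleft()
        for message, (guard, writes) in handlers.items():
            if guard <= state:  # the implemented guard passes in this state
                runs_in[message].add(state)
                following = state | writes
                if following not in seen:
                    seen.add(following)
                    queue.append(following)
    return runs_in


runs_in = handler_states(HANDLERS)
```

In this model `OPEN_CHANNEL` runs in a state that lacks `authenticated`. The table only records that behavior; whether it is wrong depends on the required ordering, which has to come from a source other than these guards.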

### 3. Walk the early-reachable attack surface

- From each entry point, trace forward and record every sensitive or complex path executable before the authentication boundary, before a required transition, or without victim interaction; a path enters the inventory when it is early against any of the three. Never assert reachability from file names, docs, or configuration intent: trace the actual code path from the entry point and record it.
- Patterns to check while walking: dispatch tables that register handlers for all states and leave state checking to each handler; cryptographic parsing of attacker-supplied material (certificate chains, tickets, signatures) before any identity is established; resumption and fast-path machinery that runs application-adjacent code before full authentication completes; unauthenticated control or diagnostic messages multiplexed into an otherwise authenticated channel; error paths that format, reflect, or log attacker input pre-authentication; session objects allocated and mutated for unauthenticated peers, building up state before identity is established.
- For each item record: the entry point, the trace, the boundaries it is early against, the configuration required (or none), and the reachable lines of code (LoC). Name the counting unit once, count the project's own code, and name large third-party or standard-library closures separately, without counting code that lies outside the target.
- If a trace cannot be completed, the item is unproven: excluded from every claim and count, listed separately with what blocked the trace.
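
The walk against the authentication boundary can be sketched as a breadth-first search over a call graph. The graph, function names, and option name are hypothetical, and the sketch keeps one shortest trace per function; the real traces come from reading the code.

```python
from collections import deque

# Hypothetical call graph: caller -> [(callee, option required or None)]
EDGES = {
    "listener": [("read_msg", None)],
    "read_msg": [("parse_cert", None), ("diag_handler", "enable_diag"),
                 ("check_auth", None)],
    "parse_cert": [("plugin_callback", None)],
    "check_auth": [("open_session", None)],
}
AUTH_SUCCESS = {("check_auth", "open_session")}   # edges that cross the boundary
UNRESOLVED = {("parse_cert", "plugin_callback")}  # calls the trace cannot confirm


def walk_pre_auth(entry):
    """Return (proven, unproven); proven maps function -> (trace, options)."""
    proven = {entry: ([entry], frozenset())}
    blocked = {}
    queue = deque([entry])
    while queue:
        node = queue.popleft()
        trace, options = proven[node]
        for callee, option in EDGES.get(node, []):
            if (node, callee) in AUTH_SUCCESS or callee in proven:
                continue
            if (node, callee) in UNRESOLVED:
                blocked[callee] = "unresolved call from " + node
                continue
            # A gated edge is followed; its option is recorded, not used to prune.
            needed = (options | {option}) if option else options
            proven[callee] = (trace + [callee], needed)
            queue.append(callee)
    # A function proven by another route is no longer unproven.
    return proven, {f: why for f, why in blocked.items() if f not in proven}


proven, unproven = walk_pre_auth("listener")
```

The search stops at the success edge rather than at `check_auth`, so the authentication code itself stays inside the pre-authentication set.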

### 4. Compare implemented ordering against required ordering

For every message or input type, compare the earliest state at which the implementation processes it against the earliest state at which the required ordering permits it. Every gap is a finding. Three shapes to check:

- **Missing state guard**: the handler is dispatchable in states where the message is not valid, and nothing checks.
- **Parse before state check**: a guard exists, but the message body is parsed, decompressed, or verified before the guard runs; everything the parser touches is early-reachable even though the message is eventually rejected.
- **Out-of-order and repeated transitions**: transition messages are accepted in an order the protocol forbids, or accepted again where the required ordering permits the transition only once, re-entering code that was supposed to run once. A repeated hello, renegotiation, or re-keying is a gap only where the protocol forbids the repetition.
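
A toy connection showing each shape, plus a correctly gated handler for contrast. The class, handlers, and protocol rules are hypothetical: the sketch assumes channel and data messages require exchanged keys and that hello is permitted once.

```python
import zlib


class ToyConnection:
    """Hypothetical handlers; `executed` logs code that actually ran."""

    def __init__(self):
        self.hello_seen = False
        self.keys_ready = False
        self.executed = []

    def on_open_channel(self):
        # Missing state guard: keys_ready is never consulted.
        self.executed.append("open_channel")

    def on_data(self, body):
        # Parse before state check: the decompressor runs before the guard.
        payload = zlib.decompress(body)
        self.executed.append("decompress")
        if not self.keys_ready:
            return None  # rejected, but only after the body was processed
        return payload

    def on_hello(self):
        # Repeated transition: hello_seen is written but never checked.
        self.hello_seen = True
        self.executed.append("hello")

    def on_data_gated(self, body):
        # Correctly gated: rejected before the body is touched.
        if not self.keys_ready:
            return None
        self.executed.append("decompress")
        return zlib.decompress(body)
```

Before keys are ready, `on_data` and `on_data_gated` both reject a well-formed message, so the peer sees the same result; only the order of statements separates the gap from the gated case.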

Distinguish processing from rejection: a message rejected at dispatch before its body is touched is correctly gated; the finding is handler or parser code actually executing early.
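
The comparison itself can be sketched as two tables filled from different sources. The states, messages, and `ordering_gaps` function are hypothetical, and a single linear state order is an assumption. The implemented table records the earliest state in which handler or parser code executes, not the earliest state in which the message merely arrives.

```python
# Hypothetical linear state order, earliest first.
ORDER = ["start", "hello_done", "keys_done", "authenticated"]
RANK = {state: position for position, state in enumerate(ORDER)}

# Earliest state in which the body is touched (read from the code).
IMPLEMENTED = {"HELLO": "start", "DATA": "start", "OPEN_CHANNEL": "keys_done",
               "CLOSE": "authenticated", "PING": "start"}

# Earliest permitted state and the evidence label (never read from the guards).
REQUIRED = {
    "HELLO": ("start", "spec-verified"),
    "DATA": ("keys_done", "spec-recalled"),
    "OPEN_CHANNEL": ("authenticated", "code-reconstructed"),
    "CLOSE": ("authenticated", "spec-verified"),
    "PING": (None, "unconstrained"),
}


def ordering_gaps(implemented, required):
    """Return message -> (processed in, permitted from, evidence label)."""
    gaps = {}
    for message, actual in implemented.items():
        permitted, label = required[message]
        if permitted is not None and RANK[actual] < RANK[permitted]:
            gaps[message] = (actual, permitted, label)
    return gaps


gaps = ordering_gaps(IMPLEMENTED, REQUIRED)
```

An earliest-state comparison catches early processing but not a forbidden repeat, since a second hello arrives late rather than early; repeats need their own check.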

### 5. Measure sensitivity and complexity

Record per item the sensitivity properties and the complexity numbers defined above. Report numbers, not adjectives: a path is "complexity 41 across 212 lines with 9 allocation sites", not "very complex". Name how each measure was taken, and record n/a where a measure does not fit the language or format, rather than inventing a number. Count by reading, with the text tools that SKILL.md allows; run no complexity tool.
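
A sketch of one possible record format, reusing the numbers from the example above. The `format_measures` function, the method notes, and the remaining values are hypothetical; the point is that each number carries its method and that n/a stays distinct from zero.

```python
def format_measures(measures):
    """Render name -> (value, method); None means the measure does not apply."""
    parts = []
    for name, (value, method) in measures.items():
        shown = "n/a" if value is None else str(value)  # 0 is a real count
        parts.append(f"{name}: {shown} ({method})")
    return "; ".join(parts)


# Hypothetical item and method notes.
line = format_measures({
    "complexity": (41, "decision points plus one, by reading"),
    "lines": (212, "non-blank, non-comment"),
    "allocation sites": (9, "text search, confirmed by reading"),
    "state writes": (0, "none found on the trace"),
    "length fields": (None, "text format"),
})
```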

### 6. Classify intent and rank the inventory

- Classify every item: **intended-early** when its function requires running before the boundary (identity cannot be checked without parsing the credential, a session cannot be negotiated without parsing the hello); **unintended-early** when nothing about its function requires early execution and the reachability follows from dispatch structure, a missing or late guard, or an ordering accident. Early reachability is often deliberate and necessary; separate the cases with recorded evidence, never by assumption. For a library or framework, the documented default posture is developer intent: code that is early because the embedding application configures no boundary is intended-early, noted as such. Where the evidence is genuinely ambiguous, classify as unknown and ask the user.
- Rank by exposure first: pre-authentication 0-click paths go at the top, and a path early against more boundaries ranks higher. Within an exposure tier, rank by sensitivity-property count, then by the complexity measures.
- Intended-early items head the audit-attention list: they cannot be moved, so they earn scrutiny in proportion to their exposure. Unintended-early items, every state-ordering gap from step 4, and boundary bookkeeping defects are findings; for each, name the smallest change that would fix it (add the state guard, check state before parsing, gate the dispatch, record the crossing). Naming the direction is in scope; designing and applying the change is not.
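
The ranking rule can be sketched as a lexicographic sort key. The item fields and values are hypothetical, and ordering the complexity measures as cyclomatic complexity, then LoC, is an assumption; the procedure does not fix an order among them.

```python
def rank_key(item):
    """Larger tuples rank higher; the fields are hypothetical."""
    early = item["boundaries"]
    return (
        {"authentication", "interaction"} <= early,  # pre-auth 0-click on top
        len(early),                                  # more boundaries rank higher
        item["sensitivity_count"],
        item["cyclomatic"],                          # assumed tiebreak order
        item["loc"],
    )


def make(name, boundaries, sensitivity_count, cyclomatic, loc):
    """Build a hypothetical inventory item."""
    return {"name": name, "boundaries": set(boundaries),
            "sensitivity_count": sensitivity_count,
            "cyclomatic": cyclomatic, "loc": loc}


items = [
    make("cert_parser", ["authentication", "interaction"], 2, 41, 212),
    make("diag_handler", ["authentication", "interaction", "protocol-state"], 1, 5, 30),
    make("rekey", ["interaction", "protocol-state"], 5, 60, 400),
    make("ticket_decoder", ["authentication", "interaction"], 3, 10, 80),
]
ranked = [i["name"] for i in sorted(items, key=rank_key, reverse=True)]
```

Because exposure leads the key, `rekey` ranks last despite having the highest sensitivity and complexity numbers.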

### 7. Validate adversarially

Every finding (unintended-early items, state-ordering gaps, and boundary bookkeeping defects) goes to a clean agent ("Adversarial validation: the clean agent" in SKILL.md). Give it the claim and its coordinates, never your trace or notes. Only confirmed findings enter the report and the counts; refuted and unresolved items are recorded separately. Inventory items that are not findings keep their recorded traces; the clean agent's time goes to the findings.
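
A minimal sketch of what crosses to the clean agent and what comes back into the counts. The field names, verdict strings, and both functions are hypothetical; SKILL.md, not this sketch, defines the clean-agent protocol.

```python
def brief(finding):
    """Build the finding's part of the clean agent's input from an allowlist of fields."""
    return {key: finding[key] for key in ("id", "claim", "coordinates")}


def partition(findings, verdicts):
    """Split findings into counted (confirmed) and recorded separately."""
    counted, separate = [], []
    for finding in findings:
        # A finding with no verdict is treated as unresolved.
        verdict = verdicts.get(finding["id"], "unresolved")
        if verdict == "confirmed":
            counted.append(finding["id"])
        else:
            separate.append((finding["id"], verdict))
    return counted, separate


# Hypothetical findings and verdicts.
findings = [
    {"id": "F1", "claim": "body parsed before guard",
     "coordinates": "conn.c:88", "trace": ["a", "b"], "notes": "private"},
    {"id": "F2", "claim": "missing guard", "coordinates": "disp.c:12"},
    {"id": "F3", "claim": "repeated hello", "coordinates": "hello.c:40"},
]
counted, separate = partition(findings, {"F1": "confirmed", "F2": "refuted"})
```

An allowlist is safer than deleting the trace and notes, because a field added to the record later stays out of the brief by default.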

### 8. Write the handoff and give the report

- Keep each finding's record under findings/, and every other item's trace in inventory.md, so every claim can be checked against its trace.
- Write this stage's findings/ and inventory.md in the layout that SKILL.md gives, and give its report as your final message; the report stands alone.
- Write handoff.md for stage 3 per the specification in SKILL.md: the pin, the entry points, the authentication boundary locations one per mechanism with file:line, a summary of the implemented state machine (state variables and dispatch structure), the security enforcement points recorded along the way, counts of intended-early and unintended-early items, summary numbers, and open items.
- Report numbers, not adjectives: entry points inventoried; LoC reachable before each boundary (absolute and as % of core LoC, recording what you counted as "core", both configurations reported where a boundary is configuration-created); items per boundary and per intent class; state-ordering findings by shape; unintended-early and boundary-bookkeeping findings by boundary; unproven items listed separately.
- STOP before you publish or report anything. Vulnerability reports, public patches, and maintainer contact are the user's, not yours. Leave the inventory and the findings for the user.
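
A worked example of the LoC numbers for a configuration-created authentication boundary. The function names and line counts are hypothetical, and counting each function once (the union across traces) is an assumption that keeps shared code from being counted twice.

```python
# Hypothetical "core": the project's own functions and their LoC.
CORE_LOC = {"read_msg": 120, "parse_cert": 300, "check_auth": 80,
            "diag_handler": 100, "session": 400}


def reachable_loc(traces):
    """Return (absolute LoC, % of core) over the union of traced functions."""
    functions = set().union(*traces)
    loc = sum(CORE_LOC[name] for name in functions)
    return loc, round(100 * loc / sum(CORE_LOC.values()), 1)


strongest_auth = [{"read_msg", "parse_cert"}, {"read_msg", "check_auth"},
                  {"read_msg", "diag_handler"}]
# Assumed default: authentication is off, so session code is pre-auth too.
default_config = strongest_auth + [{"read_msg", "session"}]

report = {"boundary-maximizing": reachable_loc(strongest_auth),  # (600, 60.0)
          "default": reachable_loc(default_config)}              # (1000, 100.0)
```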

## Scope and limits

- This audit is configuration-independent identification. Stage 1 covers what the default configuration reaches and gates what default functionality does not use; stage 3 covers how non-default configuration combinations interact, silently disabling enforcement or leaving accepted-but-inconsistent state. The stages compose: mark an unintended-early path as a candidate for gating in a future stage-1 run when it is reachable in the default configuration and unused by default functionality; the authentication boundary and state guards recorded here go into the handoff as enforcement points for stage 3. Only this audit covers code that is used, intended, and cannot be gated; such code can only be audited in proportion to its exposure.
- Reachability ordering, not protocol conformance: the audit compares when input is processed against when it is permitted, and makes no broader compliance claims.
- An inventory item is an audit priority, not a vulnerability; no exploitability is claimed, and severity of individual bugs found along the way is not the point.
- Compare every message type against every state across every configuration; that breadth does not relax the evidence rule, and every claim still needs a recorded trace.

## Pause and ask the user when

- A trace cannot be completed but the item would rank high on exposure and complexity.
- The implemented ordering diverges from the written definition in a way that looks deliberate (compatibility with non-conforming peers is common), and the intent classification hinges on evidence the code does not show.
- You find a likely vulnerability mid-audit: flag it immediately, treat the details as sensitive, and leave all reporting (coordinated disclosure included) to the user.
- You are about to contact upstream, file a report, or publish anything externally: STOP, the user does this.

## Done when

- [ ] The pin from the starting instructions recorded with the results.
- [ ] Authentication boundary locations and the implemented state machine recorded with file:line; every required ordering recorded with its spec section, recalled quote, or intent source, and labeled spec-verified, spec-recalled, code-reconstructed, or unconstrained.
- [ ] Every inventory item has a recorded trace from a named entry point; unproven items are excluded from all counts and listed separately.
- [ ] Every item records the boundaries it is early against, the configuration required or none, its sensitivity properties, and its complexity numbers.
- [ ] Every item classified intended-early, unintended-early, or unknown, with recorded evidence; unknowns queued for the user.
- [ ] Every state-ordering gap classified by shape (missing guard, parse before check, out-of-order or repeated acceptance).
- [ ] Findings name the smallest change that would fix them; no gates or patches designed or applied.
- [ ] Results measured: entry points, LoC before each boundary (absolute and % of core, with "core" defined), items per boundary and intent class, state-ordering findings by shape, unintended-early and boundary-bookkeeping findings by boundary.
- [ ] Every finding confirmed by a clean agent; refuted and unresolved items recorded separately and excluded from all counts.
- [ ] findings/, inventory.md and handoff.md written in the layout that SKILL.md gives, on local disk only, and the report given as the final message.
- [ ] No network access occurred.
- [ ] Nothing was published, reported or sent to anyone on the user's behalf.
