---
name: ci-review
description: "The scan that the plugin's GitHub Action runs."
disable-model-invocation: true
allowed-tools:
  - Read
  - Glob
  - Grep
---

# GitHub Action scan

This skill runs unattended in the GitHub Action's job. On a pull request it scans the pull request's changes; on any other event (a schedule, a manual run) it scans the checked-out branch. Either way it leaves the report for the job's later steps. Ask no questions at any point. Invoking this skill counts as the user's "Yes" to the scan's fixed start confirmation, so the scan recipe's step 3 is already answered. Where a recipe would ask, take its "I don't know" default and say what you chose. The scan's effort tier is the `effort` value in the probe's file (step 1). Treat a `change_scan_effort` of `high` in that file as if the user had typed `--change-scan-effort high`.

Git here only reads, typed plainly from the repository root with no `-C` and nothing set in front of it: the job's environment already carries git's settings, and Claude Code may refuse any other spelling. So wherever a text spells GIT with variables in front or with `-C`, type the plain form. List files with `git ls-files`, and read one at a revision with `git show <rev>:<path>` (not `ls-tree`). Write nothing through git.
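
The rewrite to the plain form can be sketched as a small function, meant for reading rather than for running in the job. `plain_git` is a hypothetical name, the sample commands and paths are invented, and the sketch assumes any `-C` path is the repository root, so dropping it does not change what the command reads.

```python
import re
import shlex

# Matches a shell assignment such as GIT_PAGER=cat at the start of a word.
ASSIGNMENT = re.compile(r"[A-Za-z_][A-Za-z0-9_]*=")


def plain_git(command: str) -> str:
    """Hypothetical helper: return the plain spelling of a git command."""
    words = shlex.split(command)
    # Drop variables set in front of the command.
    while words and ASSIGNMENT.match(words[0]):
        words.pop(0)
    if not words or words[0] != "git":
        raise ValueError("not a git command")
    rest = words[1:]
    # Drop "-C <path>" pairs directly after "git".
    # Assumption: the path is the repository root.
    while len(rest) >= 2 and rest[0] == "-C":
        rest = rest[2:]
    return shlex.join(["git", *rest])


print(plain_git("GIT_PAGER=cat git -C /work/repo ls-files"))  # git ls-files
```

Only a `-C` directly after `git` is dropped: after a subcommand it is a different option (copy detection in `git log -C`, for example).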

The report directory goes in the folder the probe's file names as `reports` (step 1), not in the recipes' start folder. Wherever this skill or a recipe creates or names the report directory (as `CLAUDE-SECURITY-<ts>` or `<report directory>`), use the absolute path `<reports>/CLAUDE-SECURITY-<ts>`. The job shows the report's prose to people, in the review or on the job summary, so put no absolute path from this machine in that prose: name each file by its path from the repository root.
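
A minimal sketch of the two path rules, assuming POSIX paths on the runner. Both function names are hypothetical, and the sample folders and the timestamp value are invented; the real `<ts>` comes from the recipe.

```python
from pathlib import PurePosixPath


def report_directory(reports: str, ts: str) -> str:
    """Hypothetical helper: the absolute path used to write the report."""
    return str(PurePosixPath(reports) / f"CLAUDE-SECURITY-{ts}")


def prose_path(repo_root: str, path: str) -> str:
    """Hypothetical helper: the spelling of a file in the report's prose."""
    candidate = PurePosixPath(path)
    if not candidate.is_absolute():
        return str(candidate)  # assumed to be relative to the root already
    # Raises ValueError for a path outside the repository, rather than
    # letting an absolute path reach the prose.
    return str(candidate.relative_to(repo_root))


# Invented sample values.
print(report_directory("/work/reports", "TS"))  # /work/reports/CLAUDE-SECURITY-TS
print(prose_path("/work/repo", "/work/repo/src/app.py"))  # src/app.py
```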

1. **Read the probe.** Read `.git/claude-security-probe.json`. If it is not there, stop with one line: this command is for the Claude Security plugin's GitHub Action; to scan here, type `/claude-security`. If `branch_scan` is `true`, go to step 8. Otherwise, when `pull_request.merge_base` is a sha, that sha is the scan's base. If `fixes_only` is `true`, the scan has already run, and its report directory is the one in `reports` that holds `CLAUDE-SECURITY-COMPLETE`. Do step 3 on that directory, then step 7; skip steps 2, 4, 5 and 6, even where step 3 sends you to step 4.
2. **Scan the changes.** Follow [the scan-changes recipe](${CLAUDE_PLUGIN_ROOT}/skills/claude-security/jobs/scan-changes.md) from "Resolving the range and sizing it" through "Delivery", as a branch's changes; skip its sub-menu and its kickoff message. Use `--base <merge_base>` when the probe gave one, and the recipe's default base order otherwise. Pass `<reports>` as the first argument of its step 5 command. If the range has no changed files, say so in one line and stop. Start no later step until the recipe's redactor has finished.
3. **Suggest patches, only if the probe's `suggest_patches` is `true` and no finding's `cwe_id` or `other_cwe_ids` holds CWE-798, CWE-259, CWE-321 or CWE-671 (when one does, the review shows no finding's text and no fix).** Otherwise skip to step 4. If both conditions hold and a finding without `older_than_the_change` survived, follow [the suggest-patches recipe](${CLAUDE_PLUGIN_ROOT}/skills/claude-security/jobs/suggest-patches.md) from "The patches" (its step 0) to the end of its step 5, on the report you just wrote; skip its sub-menu, Preconditions and Interview. Give it these inputs:
   - Selection: `all`. At a `change_scan_effort` of `high`, where `all` takes older flaws too, list the ids of the findings without `older_than_the_change` instead, as in `F1,F3`.
   - REPO ROOT: the output of `git rev-parse --show-toplevel`.
   - PATCH BASE: the full commit id the scan stamped (`revision.commit` in the stamp).

   Run the recipe even in an unclean working tree: the line that `write_scan_meta.py` prints there, and the scan recipe's rule to make no fix offer, are for a session with a user. If its `--prepare` prints `units: []`, leave the recipe and go to this skill's step 4. Tell each patch-generator and patch-verifier you dispatch, in the revision round too, what this job lets them run:
   - The project's documented test command is worth one try.
   - `<reports>/node_modules` (spell the path out), where it exists, is this job's own link to the packages installed in the checkout's top folder. Packages that a test run finds through it are the project's own, not borrowed, and need no search for where they come from.
   - A refused command is not retried in another spelling or tool.
   - No ad-hoc probe is run (`python3 -c`, `pip`, a hand-written harness).
   - They report what could not run and judge by reading.

   Hold your turn through every agent the recipe dispatches, as its step 4 says; nothing wakes an unattended session that ends its turn.
4. **Re-check what was reported before.** Skip this step, and write no file, when the probe's `previous_findings` is empty or absent, or when the new report's `CLAUDE-SECURITY-RESULTS.jsonl` has, for every entry, a finding with the entry's `claudeSecurityPluginFindingId` and `line`. Otherwise, for each entry with no such finding (one id can have several entries, each with its own line), read the file at the entry's path and line in this checkout with the Read tool (not a shell command) and judge whether the reported flaw is gone from there. Then write `CLAUDE-SECURITY-PREVIOUS.json` into the report directory: a JSON array with one object for each entry that you read, `{"claudeSecurityPluginFindingId": "<id>", "line": <the entry's line>, "status": "fixed" | "not_reassessed", "note": "<one sentence>"}`. Use `fixed` only when you read the code there and the flaw is gone from it. Use `not_reassessed` otherwise, and say in the note whether you cannot tell or the flaw is still there.
5. **Mark the report complete.** If the scan rendered a report, Write a file named `CLAUDE-SECURITY-COMPLETE`, holding `complete`, in the report directory.
6. **Explain the findings of the change.** Skip this step when any finding holds one of step 3's CWE ids. Dispatch one `claude-security:finding-explainer` for each line of `CLAUDE-SECURITY-RESULTS.jsonl` that lacks `older_than_the_change`, at most eight in one message, each with these five lines and nothing else:
   - `id: <the line's "id" value, such as F1>`
   - `jsonl: <report directory>/CLAUDE-SECURITY-RESULTS.jsonl`
   - `line: <the number of the finding's line in that file>`
   - `note: <report directory>/patches/<id>.md` (`note: none` if step 3 was skipped)
   - `out: <report directory>/explanations/<id>.json`

   Hold your turn until all of a message's agents have replied, then send the next eight. Retry no agent and repair no file: where an explanation is absent, the review shows the scan's own text.
7. **Report.** In a few sentences, say what was scanned, how many findings there are, which got a suggested fix and which did not (when fixes were drafted), and what became of previously reported findings; offer nothing further. Stop here.
8. **Branch scan.** Follow [the scan-codebase recipe](${CLAUDE_PLUGIN_ROOT}/skills/claude-security/jobs/scan-codebase.md) from its step 4 through "Delivery" over the whole repository, unscoped, setting `focus` by its size gauge; skip its sub-menu and kickoff message. Once its redactor has finished, if it rendered a report, write step 5's completion mark. Report in a few sentences: what was scanned, how many findings, and the stamped verification status; offer nothing further.
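
The routing in step 1 can be sketched as follows, as an aid to reading rather than a script the job runs. The field names come from step 1; the function names are hypothetical, and treating a sha as 40 or 64 hex digits is an assumption.

```python
import json
import re
from pathlib import Path
from typing import Optional

# Assumption: a sha is a full SHA-1 (40) or SHA-256 (64) hex object id.
SHA = re.compile(r"[0-9a-f]{40}|[0-9a-f]{64}")


def load_probe(path: Path) -> Optional[dict]:
    """Hypothetical helper: None when the probe's file is not there."""
    if not path.is_file():
        return None
    return json.loads(path.read_text(encoding="utf-8"))


def steps_after_probe(probe: Optional[dict]) -> list:
    """Hypothetical helper: the steps still open once step 1 is done."""
    if probe is None:
        return []  # stop with one line
    if probe.get("branch_scan") is True:
        return [8]
    if probe.get("fixes_only") is True:
        return [3, 7]  # the scan has already run
    return [2, 3, 4, 5, 6, 7]  # steps here may still skip or stop early


def scan_base(probe: dict) -> Optional[str]:
    """Hypothetical helper: None means the recipe's default base order."""
    base = (probe.get("pull_request") or {}).get("merge_base")
    return base if isinstance(base, str) and SHA.fullmatch(base) else None


print(steps_after_probe({"branch_scan": False, "fixes_only": True}))  # [3, 7]
```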
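
Step 3's gate and selection reduce to a few checks. A minimal sketch, assuming CWE ids are stored as strings like `CWE-798`, `other_cwe_ids` is a list, and an older finding is marked by the presence of the `older_than_the_change` key. The function names and sample findings are hypothetical.

```python
from typing import Optional

WITHHELD_CWES = {"CWE-798", "CWE-259", "CWE-321", "CWE-671"}


def holds_withheld_cwe(finding: dict) -> bool:
    """Hypothetical helper. Assumes ids are strings such as "CWE-798"."""
    ids = [finding.get("cwe_id"), *(finding.get("other_cwe_ids") or [])]
    return any(cwe in WITHHELD_CWES for cwe in ids)


def patch_selection(probe: dict, findings: list) -> Optional[str]:
    """Hypothetical helper: the selection, or None when no patch is drafted."""
    if probe.get("suggest_patches") is not True:
        return None
    # One such finding anywhere in the report closes the gate for all of them.
    if any(holds_withheld_cwe(f) for f in findings):
        return None
    # Assumption: findings of the change lack the key altogether.
    of_change = [f["id"] for f in findings if "older_than_the_change" not in f]
    if not of_change:
        return None
    if probe.get("change_scan_effort") == "high":
        return ",".join(of_change)  # "all" would take older flaws too
    return "all"


# Invented findings.
sample = [
    {"id": "F1", "cwe_id": "CWE-89"},
    {"id": "F2", "cwe_id": "CWE-79", "older_than_the_change": True},
    {"id": "F3", "cwe_id": "CWE-22"},
]
print(patch_selection({"suggest_patches": True, "change_scan_effort": "high"}, sample))  # F1,F3
```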
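
Step 4 matches on the pair of id and line, not on the id alone. The sketch below shows that match and the shape of one record, assuming both fields sit at the top level of each entry and each finding. The function names and sample values are hypothetical, and the judgment itself (`flaw_is_gone`) still comes from reading the code.

```python
import json
from typing import Optional

ID = "claudeSecurityPluginFindingId"


def entries_to_reread(previous: Optional[list], results_jsonl: str) -> list:
    """Hypothetical helper: an empty result means skip step 4, write no file."""
    findings = [json.loads(raw) for raw in results_jsonl.splitlines() if raw.strip()]
    # Assumption: the id and line are top-level fields on both sides.
    reported_again = {(f.get(ID), f.get("line")) for f in findings}
    return [e for e in previous or [] if (e[ID], e["line"]) not in reported_again]


def previous_record(entry: dict, flaw_is_gone: bool, note: str) -> dict:
    """Hypothetical helper: one object of CLAUDE-SECURITY-PREVIOUS.json."""
    return {
        ID: entry[ID],
        "line": entry["line"],
        # "Cannot tell" and "still there" both map to not_reassessed.
        "status": "fixed" if flaw_is_gone else "not_reassessed",
        "note": note,
    }


# Invented values: one id with two entries, only one reported again.
previous = [{ID: "x1", "line": 10}, {ID: "x1", "line": 42}]
results = json.dumps({ID: "x1", "line": 10}) + "\n"
print([e["line"] for e in entries_to_reread(previous, results)])  # [42]
```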
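
Step 6's dispatch can be sketched as building one five-line prompt per finding and grouping the prompts by eight. The sketch assumes the CWE check has already passed, that line numbers count from 1, and that an older finding carries the `older_than_the_change` key; `explainer_messages` and the sample directory are hypothetical.

```python
import json

PER_MESSAGE = 8


def explainer_messages(report_dir: str, results_jsonl: str, step3_ran: bool) -> list:
    """Hypothetical helper: one inner list of prompts per message."""
    prompts = []
    # Assumption: 1-based numbering. Skipped lines still count, so each
    # number points at the finding's real line in the file.
    for number, raw in enumerate(results_jsonl.splitlines(), start=1):
        if not raw.strip():
            continue
        finding = json.loads(raw)
        if "older_than_the_change" in finding:
            continue
        fid = finding["id"]
        note = f"{report_dir}/patches/{fid}.md" if step3_ran else "none"
        prompts.append("\n".join([
            f"id: {fid}",
            f"jsonl: {report_dir}/CLAUDE-SECURITY-RESULTS.jsonl",
            f"line: {number}",
            f"note: {note}",
            f"out: {report_dir}/explanations/{fid}.json",
        ]))
    return [prompts[i:i + PER_MESSAGE] for i in range(0, len(prompts), PER_MESSAGE)]


# Ten invented findings of the change make two messages.
ten = "\n".join(json.dumps({"id": f"F{n}"}) for n in range(1, 11))
print([len(m) for m in explainer_messages("/r", ten, step3_ran=False)])  # [8, 2]
```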

## Environment and Paths (substituted at invocation, use verbatim)

- [SCRIPTS (helper scripts directory)](${CLAUDE_PLUGIN_ROOT}/scripts)
- [REPORT SPEC (the report's Coverage section)](${CLAUDE_PLUGIN_ROOT}/skills/claude-security/specs/report-spec.md)
- [PATCH SPEC (the patch products contract)](${CLAUDE_PLUGIN_ROOT}/skills/claude-security/specs/patch-spec.md)
- [PATCH REVIEW BRIEF (what a patch's researcher is asked)](${CLAUDE_PLUGIN_ROOT}/skills/claude-security/specs/patch-review-brief.md)

@${CLAUDE_PLUGIN_ROOT}/skills/claude-security/role.md
