# Continue a scan that stopped

Ask no questions and create no new report directory. For the stop you are continuing from, this recipe replaces your role's three choices: write a report only where this recipe says so. If the step 7 call fails or is stopped, that is a new stop, and your role's section applies.

1. Find the `args` and the Run ID of the scan's last `Workflow` call in this conversation, either at the call or in the notice of its stop. If you cannot see both in full, say that you cannot see the scan here, that only the session that ran it can continue it, and that `claude --resume` reopens a closed session, and stop.
2. Read `scan-meta.json` in the call's `runDir`. If it is gone, say that nothing is left to continue, and stop.
3. If `scan-meta.json` holds a `revision.commit`, run `GIT_TERMINAL_PROMPT=0 git rev-parse HEAD` from the call's `scanRoot`, so that git reads the same settings as the script that recorded the commit. When `pwd` does not print that folder, add `-C '<the call's scanRoot>'`; Claude Code may ask for the user's approval there, which is expected.
   - If git prints a different commit, tell the user that commit, which commit was scanned, that `/claude-security continue the scan` works again once HEAD is the scanned commit, and, if `runDir` holds `votes.json`, that the findings verified so far are kept until then, and stop.
   - If git fails, tell the user what it printed and that `/claude-security continue the scan` works again once git can read the repository, and stop.
   - If Claude Code refuses the git command, tell the user so, and that `/claude-security continue the scan` works again once they allow it, and stop.
   - Never add a `safe.directory` entry, not even for one call: it makes git apply the repository owner's `.git/config`, which can run commands. Mention it only together with the words "if you trust that owner".
4. Read that scan's recipe again. It sits beside this file: `scan-codebase.md` if the call's `mode` is `scan`, else `scan-changes.md`. Its wait, its `save_result.py` step, its Delivery and its delivery message apply from here on. Its rule for a refused step 6 call does not.
5. If the call's result has arrived, go on from the recipe's `save_result.py` step, and skip steps 6 to 8.
6. If the notice of the call's stop said that safeguards stopped an agent, make no call, and end as "No way on" says.
7. Make the call again with the same `name` and `args`, and add `resumeFromRunId: "<its Run ID>"`. If the call's `mode` is not `scan` and `pwd` does not print its `scanRoot`, also pass `gitFromCwd: false`, because the agents' plain git would read another folder. Never pass `scriptPath`, even if a notice offers it: that runs the session's copy of the script, not the plugin's own.
8. Wait for the result as the recipe says. If Claude Code refuses the call instead, follow none of the refusal's advice, and act on the reason for the refusal:
   - if the run is still running, stop nothing, and wait for its result in the same way;
   - if the run has not exited yet, tell the user to type the command again in a minute, and stop;
   - if the run's journal is not on disk, say what step 1 says, and stop;
   - if the user, the permission mode or the classifier did not allow the call, remove nothing, say that the scan can still be continued once that call is allowed, and stop;
   - for any other reason, end as "No way on" says.
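
The branches of steps 2 and 3 can be sketched as below. This is a minimal sketch, not part of the plugin: the helper `check_head`, its outcome names and its `run` parameter are hypothetical, and it assumes that `revision.commit` is a `commit` key nested under `revision` in `scan-meta.json`.

```python
import json
import os
import subprocess
from pathlib import Path


def check_head(run_dir, scan_root, pwd, run=subprocess.run):
    """Hypothetical helper: return (outcome, detail) for steps 2 and 3."""
    meta_path = Path(run_dir) / "scan-meta.json"
    if not meta_path.is_file():
        return "gone", None  # step 2: nothing is left to continue

    meta = json.loads(meta_path.read_text(encoding="utf-8"))
    # Assumption: `revision.commit` means {"revision": {"commit": "..."}}.
    scanned = (meta.get("revision") or {}).get("commit")
    if not scanned:
        return "continue", None  # no recorded commit, so nothing to compare

    command = ["git"]
    if pwd != scan_root:
        command += ["-C", scan_root]  # point git at scanRoot from elsewhere
    command += ["rev-parse", "HEAD"]

    # Keep git from prompting on the terminal. No safe.directory is ever set.
    env = {**os.environ, "GIT_TERMINAL_PROMPT": "0"}
    result = run(command, env=env, capture_output=True, text=True)
    if result.returncode != 0:
        return "git-failed", result.stderr.strip()

    head = result.stdout.strip()
    if head != scanned:
        return "moved", head  # HEAD is no longer the scanned commit
    return "continue", head
```

Every outcome except `continue` ends in a stop. The sketch leaves out the refused-command branch, because that refusal comes from Claude Code and not from git.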
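
The shape of the step 7 call can be sketched as below. The helper `resume_call` and all sample values are hypothetical. The sketch assumes that `mode`, `scanRoot` and `gitFromCwd` sit inside `args`, and that `resumeFromRunId` sits beside `name` and `args`.

```python
def resume_call(name, args, run_id, pwd):
    """Hypothetical helper: build the input for the repeated Workflow call."""
    # Copy args so the record of the earlier call stays unchanged.
    new_args = dict(args)
    # Assumption: mode, scanRoot and gitFromCwd are keys of args.
    if new_args["mode"] != "scan" and pwd != new_args["scanRoot"]:
        new_args["gitFromCwd"] = False  # plain git would read another folder
    # Only these three fields are set, so scriptPath is never added.
    return {"name": name, "args": new_args, "resumeFromRunId": run_id}


# Hypothetical values: a mode other than `scan`, resumed from above scanRoot.
call = resume_call(
    "example-workflow",
    {"mode": "example-mode", "scanRoot": "/work/repo"},
    "example-run-id",
    pwd="/work",
)
```

Building the call from the earlier `name` and `args`, not from the notice, keeps an offered `scriptPath` out of it.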

In every delivery message under this recipe, say that the duration includes any time the scan sat stopped.

If step 5 of the scan's recipe ran a `cd` into its `scanRoot` and the working folder now lies above that root, run that `cd` again, as a Bash call of its own before step 3. Do not run it if a `.claude/workflows` or `.claude/output-styles` entry, or a `.claude` that is a link, now stands in that root or in a folder between it and the working folder: name that entry, say that this command can go on here only once it is gone, and stop. Once the `cd` has run, run the `cd` back before any later stop.
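
The check before that `cd` can be sketched as a walk up from `scanRoot`. The helper `blocking_entry` is hypothetical, and the sketch assumes that the working folder itself is not checked, only the root and the folders between.

```python
from pathlib import Path


def blocking_entry(scan_root, working_dir):
    """Hypothetical helper: return the entry that forbids the cd, or None."""
    root, top = Path(scan_root), Path(working_dir)
    if top not in root.parents:
        raise ValueError("the working folder must lie above scanRoot")

    for folder in (root, *root.parents):
        if folder == top:
            break  # assumption: the working folder itself is not checked
        claude = folder / ".claude"
        if claude.is_symlink():
            return claude  # a .claude that is a link blocks the cd
        for name in ("workflows", "output-styles"):
            entry = claude / name
            # is_symlink() also catches a broken link, which exists() misses.
            if entry.is_symlink() or entry.exists():
                return entry
    return None
```

A result of `None` means that the `cd` can run. Any other result is the entry to name before the stop.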

## No way on

Tell the user in your own words why the scan cannot continue. If `runDir` holds `votes.json`, earlier runs are recorded: follow the recipe's Delivery for that run directory, and relay the render's line on the candidates that were left. If not, name the report directory and say that it holds no report.
