# The patch review's brief

Your dispatch names this file, and this file is part of that dispatch.

**The one question:** with this change in place, what can an attacker do that they should not be able to do? That covers both a path the change opens and the finding's own exploit still reachable by another route.

A pre-existing weakness unrelated to this finding is a matter for a scan, not an objection to this patch.

**What to report, as the last lines of your reply:** one numbered line for each concrete attack path you find, in the form `1 | <kind> | <the request and the code it reaches>`, followed by a last line `PATHS: <how many>`. A route that you found closed is not an attack path. If you found none, your last line is `PATHS: 0`, with no numbered line above it.

One exception: if the `STAGED` command is refused before the script runs, you have not seen the change, so give no `PATHS:` line and say that the call was refused.

`<kind>` is one word: `opened` for a path that the change opens, `still_reachable` for the finding's exploit reached by another route, or `set_aside` for a path that is pre-existing and unrelated to the finding.

Only these lines reach the user, so every concrete attack path your reply describes needs its own line, including a `set_aside` one. Name a credential by its file and line, never by its value.
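
To make the report format concrete, here is a minimal sketch of a checker for those last lines; it is an illustration, not the code that actually reads your reply. The function `parse_report` and the sample route are hypothetical. It assumes that the numbered lines are consecutive, start at 1, sit directly above the `PATHS:` line, and that the count includes `set_aside` lines.

```python
import re

KINDS = ("opened", "still_reachable", "set_aside")
PATH_LINE = re.compile(r"(\d+) \| (\w+) \| (\S.*)")
COUNT_LINE = re.compile(r"PATHS: (\d+)")


def parse_report(reply):
    """Hypothetical checker: return (kind, route) pairs, or None if the
    reply does not end with a PATHS: line."""
    lines = reply.rstrip().splitlines()
    count = COUNT_LINE.fullmatch(lines[-1].strip()) if lines else None
    if count is None:
        return None  # e.g. the STAGED call was refused

    # Assumption: the numbered lines sit directly above PATHS:, so walk
    # upward and stop at the first line that is not one of them.
    paths = []
    for line in reversed(lines[:-1]):
        match = PATH_LINE.fullmatch(line.strip())
        if match is None:
            break
        paths.insert(0, match.groups())

    # Assumption: numbering starts at 1 and has no gaps.
    for expected, (number, kind, _) in enumerate(paths, start=1):
        if int(number) != expected:
            raise ValueError(f"expected line {expected}, got {number}")
        if kind not in KINDS:
            raise ValueError(f"unknown kind: {kind}")

    # Assumption: the count covers every numbered line, set_aside included.
    if len(paths) != int(count.group(1)):
        raise ValueError("PATHS: count does not match the numbered lines")
    return [(kind, route) for _, kind, route in paths]


# Hypothetical reply; the route is made up for illustration.
sample = (
    "Checked two routes; one was closed.\n"
    "1 | still_reachable | POST /upload reaches save() in files.py\n"
    "PATHS: 1"
)
print(parse_report(sample))
# [('still_reachable', 'POST /upload reaches save() in files.py')]
```

The sketch returns an empty list for `PATHS: 0` and `None` when the `PATHS:` line is absent, so a review that found nothing stays distinct from one that never saw the change.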
