# Patch products specification

The shape of what the fix job writes, in two halves: the working record the Security Lead writes by hand (`patches.json`), and the products `patch_artifacts.py` renders from that record and from the raw diffs git wrote. This mirrors `report-spec.md`: the model narrates and decides, and the script writes the files, so no diff byte and no confidence claim is ever re-typed by a model on its way to the user.

## The working record — `patches.json`

Written by the Security Lead into the patch working ground (`<report dir>/.claude-security-run/patch-<ts>/patches.json`). One object with a `units` array, one entry per selected finding:

```json
{
  "units": [
    {
      "id": "F1",
      "title": "SQL injection in report export query",
      "status": "patch_written",
      "summary": "The export endpoint interpolated the user-supplied table name into SQL; the patch binds it against the allowlist of exportable tables instead.",
      "claims": {
        "targeted": { "state": "CONFIDENT", "evidence": "one hunk, export.py:88-94, only the query construction moved" },
        "no_new_vulnerability": { "state": "CONFIDENT", "evidence": "the allowlist is the existing EXPORT_TABLES constant; no new input reaches SQL" },
        "behaviour_unchanged": { "state": "CONFIDENT", "evidence": "tests/test_export.py covers all three exportable tables and passes" }
      },
      "untested": false,
      "tests_run": "python -m pytest tests/ -q (41 passed)",
      "reviewed_paths": ["M src/export.py"],
      "attempts": 1,
      "attack_paths": [
        { "kind": "set_aside", "text": "GET /admin/diag?host= reaches subprocess.run with shell=True at admin/diag.py:12; a command injection, pre-existing and unrelated to this finding" }
      ]
    },
    {
      "id": "F3",
      "title": "Path traversal in attachment download",
      "status": "declined",
      "attempts": 1,
      "claims": {
        "behaviour_unchanged": { "state": "UNSURE", "evidence": "no test covers the download handler and three callers pass paths I could not trace" }
      },
      "attack_paths": [
        { "kind": "still_reachable", "text": "GET /thumb?name=../../etc/passwd reaches the same unconfined attachment_path helper through the thumbnail handler" }
      ],
      "decline_reason": "I couldn't establish that the fix leaves existing download behaviour unchanged, and the fresh reviewer found the finding's exploit still reachable through the thumbnail handler, so no patch was written.",
      "recommendation": "Resolve the requested path against the attachments root and reject anything outside it before opening the file."
    },
    {
      "id": "F5",
      "title": "SQL injection via sort parameter in note search",
      "status": "declined",
      "attempts": 1,
      "confirmed": false,
      "decline_reason": "The verifier found the sort parameter only selects one of three constant column names and the query is parameterised, so the injection the report describes does not work at this revision.",
      "recommendation": "Whitelist the sort values and never format request data into the SQL string."
    }
  ]
}
```

Fields, per unit:

| field             | when                                  | meaning                                                                 |
| ----------------- | ------------------------------------- | ----------------------------------------------------------------------- |
| `id`              | always                                | the finding id, `^F[0-9]{1,9}$` — the only report-derived value acted on |
| `title`           | always                                | the finding's title, quoted                                             |
| `status`          | always                                | `patch_written`, `declined`, or `skipped_stale`                         |
| `summary`         | `patch_written`                       | one line: root cause and what the change does                           |
| `confirmed`       | a `declined` unit whose finding was not confirmed | `false` when the verifier named what in the pre-change code defeats the finding's exploit, so the unit was declined as not confirmed; `true` is accepted and carried to `patches.jsonl` but renders nothing; omitted otherwise, and ignored on a `skipped_stale` unit |
| `attempts`        | `patch_written` / `declined`          | how many fix attempts were made: 1 for every unit whose generator was dispatched, or 2 for one that went through the revision round; 0 only for a declined unit whose workspace could not be opened; ignored on a `skipped_stale` unit |
| `claims`          | `patch_written` (all three); otherwise those the verifier stated | `targeted`, `no_new_vulnerability`, `behaviour_unchanged`, each `{state, evidence}`; `state` is `CONFIDENT`, `NOT_CONFIDENT`, or `UNSURE` |
| `untested`        | `patch_written` (required, true/false)  | `true` when no test in the project's own suite exercises the patched code (a verifier's ad-hoc harness does not count) |
| `tests_run`       | `patch_written`                       | the verifier's verbatim test commands, or "none possible: …"            |
| `reviewed_paths`  | `patch_written`                       | the verifier's `REVIEWED_PATHS` (name-status form)                      |
| `attack_paths`    | `patch_written` (required, `[]` when none); otherwise when any were reported | the fresh `scan-researcher`'s attack paths, each `{kind, text}`. `kind` is the researcher's label: `opened` (by the change), `still_reachable` (the finding's exploit, by another route) or `set_aside` (pre-existing and unrelated to the finding); the exception is a still-reachable path into other code reported on a unit whose `confirmed` is false, which is recorded as `set_aside`. `text` is the path in the researcher's words, one line |
| `decline_reason`  | `declined` / `skipped_stale`          | why no patch was written, in a sentence the user can read               |
| `recommendation`  | `declined` (optional)                 | the report's original fix recommendation, so the user still has it     |
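
The "when" column of that table can be read as data. A minimal sketch of a pre-flight check on a unit, assuming the record has already been parsed from JSON; `EXPECTED` and `missing_fields` are hypothetical names, and the check covers only field presence, not values.

```python
# Fields every unit carries, whatever its status.
ALWAYS = {"id", "title", "status"}

# Hypothetical lookup: the fields each status is expected to add.
# Conditional or optional fields (confirmed, recommendation, and claims or
# attack_paths on a unit with no patch) are deliberately left out.
EXPECTED = {
    "patch_written": {
        "summary", "attempts", "claims", "untested",
        "tests_run", "reviewed_paths", "attack_paths",
    },
    "declined": {"attempts", "decline_reason"},
    "skipped_stale": {"decline_reason"},
}


def missing_fields(unit: dict) -> list[str]:
    """Return the expected field names absent from one unit, sorted."""
    # An unknown status adds nothing, so only the always-present fields apply.
    wanted = ALWAYS | EXPECTED.get(unit.get("status"), set())
    return sorted(wanted - unit.keys())
```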

A rejected attempt is not kept: neither its working tree nor its raw diff survives the run, and the declined note carries what blocked it and the attempt's diffstat instead. No field names a scratch directory or a saved diff, since the whole working ground is removed once the products are written.

`title`, `summary`, `tests_run` and each claim's `evidence` are one-line fields written into the patch's `#` comment header, and each attack path's `text` is one bullet of a note, so an embedded line break in any of them is folded to a space. Longer explanation belongs in the note fields, which are markdown body, not header lines.
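
A minimal sketch of that folding (the helper `one_line` is illustrative, not the script's own):

```python
def one_line(value: str) -> str:
    """Fold every embedded line break (LF, CRLF or CR) to a single space."""
    return " ".join(value.splitlines())
```

Without the fold, text after a break would start a header line with no `#` prefix, and a fragment such as `diff --git …` could then be mistaken for the start of the diff.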

The script refuses the record (exit 1, a message naming the field) when:

- a unit id is malformed, a status is unknown, or `attempts` is missing on a written or declined unit, is not a whole number, or is 0 on a written one;
- a `patch_written` unit lacks a claim, has any claim not `CONFIDENT`, omits `untested` or `attack_paths`, or carries an attack path not set aside;
- any attack path has an unknown kind or no text;
- a declined unit has no reason;
- `confirmed` is not true or false, is false on a unit that is not declined, or is false beside a `still_reachable` attack path;
- a required `F<n>.diff` is missing or holds no `diff --git` section;
- the record names a unit id that `--prepare` did not lay out in `findings/`.
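
The record-level rules in that list can be sketched as one function per unit. This is an illustration, not the script's code: `Refused`, `check_unit` and `prepared_ids` (the ids found in `findings/`) are hypothetical, the message wording is invented, the `F<n>.diff` check is left out, and `attempts` and `confirmed` are skipped on a `skipped_stale` unit as the field table says.

```python
import re

FINDING_ID = re.compile(r"F[0-9]{1,9}")
STATUSES = ("patch_written", "declined", "skipped_stale")
CLAIMS = ("targeted", "no_new_vulnerability", "behaviour_unchanged")
KINDS = ("opened", "still_reachable", "set_aside")


class Refused(Exception):
    """Hypothetical: the caller would print the message and exit 1."""


def check_unit(unit: dict, prepared_ids: set[str]) -> None:
    uid = unit.get("id")
    # fullmatch, because `$` alone would also accept a trailing newline.
    if not isinstance(uid, str) or not FINDING_ID.fullmatch(uid):
        raise Refused(f"id: malformed finding id {uid!r}")
    if uid not in prepared_ids:
        raise Refused(f"id: {uid} was not laid out in findings/")
    status = unit.get("status")
    if status not in STATUSES:
        raise Refused(f"{uid}.status: unknown status {status!r}")

    paths = unit.get("attack_paths", [])
    for path in paths:
        if path.get("kind") not in KINDS or not path.get("text"):
            raise Refused(f"{uid}.attack_paths: unknown kind or no text")
    if status == "skipped_stale":
        return  # attempts and confirmed are ignored here

    written = status == "patch_written"
    attempts = unit.get("attempts")
    # `type(...) is int` rejects booleans, which isinstance would let through.
    if type(attempts) is not int or attempts < (1 if written else 0):
        raise Refused(f"{uid}.attempts: missing or out of range")

    confirmed = unit.get("confirmed", True)
    if not isinstance(confirmed, bool):
        raise Refused(f"{uid}.confirmed: must be true or false")
    if not confirmed and written:
        raise Refused(f"{uid}.confirmed: false on a unit that is not declined")
    if not confirmed and any(p["kind"] == "still_reachable" for p in paths):
        raise Refused(f"{uid}.confirmed: false beside a still_reachable path")

    if not written:
        if not unit.get("decline_reason"):
            raise Refused(f"{uid}.decline_reason: missing")
        return

    claims = unit.get("claims", {})
    for name in CLAIMS:
        if claims.get(name, {}).get("state") != "CONFIDENT":
            raise Refused(f"{uid}.claims.{name}: missing or not CONFIDENT")
    if not isinstance(unit.get("untested"), bool):
        raise Refused(f"{uid}.untested: required, true or false")
    if "attack_paths" not in unit:
        raise Refused(f"{uid}.attack_paths: required, [] when none")
    if any(p["kind"] != "set_aside" for p in paths):
        raise Refused(f"{uid}.attack_paths: a path is not set aside")
```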

Patches are byte-faithful: the diff git wrote reaches `F<n>.patch` unchanged, CRLF and non-UTF-8 files included. The script also refuses to write anywhere but a `patches/` directory inside a `CLAUDE-SECURITY-<timestamp>` report folder, so a mistaken path never gets an arbitrary directory fenced with a `.gitignore`. A refusal is answered by correcting the input and rerunning the script, never by working around it.
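
One way to get both properties is to check the destination first and then handle the diff only as bytes. A minimal sketch, with hypothetical helpers `require_patches_dir` and `write_patch` and header text that is already one line per entry. It checks only the `CLAUDE-SECURITY-` prefix of the report folder, not the timestamp, whose format this spec does not fix:

```python
import re
from pathlib import Path

# Checks the prefix only; this sketch does not validate the timestamp.
REPORT_DIR = re.compile(r"CLAUDE-SECURITY-.+")
DIFF_START = re.compile(rb"^diff --git ", re.MULTILINE)


def require_patches_dir(path: Path) -> Path:
    """Refuse any destination but <report folder>/patches."""
    resolved = path.resolve()  # judge the real location, not a symlink or `..`
    if resolved.name != "patches" or not REPORT_DIR.fullmatch(resolved.parent.name):
        # SystemExit with a string prints it to stderr and exits with status 1.
        raise SystemExit(f"refusing to write to {resolved}")
    return resolved


def write_patch(patches_dir: Path, uid: str, header: list[str], diff_path: Path) -> Path:
    """Write the `#` header, then the diff exactly as git wrote it."""
    out_dir = require_patches_dir(patches_dir)
    diff = diff_path.read_bytes()  # never decoded, so CRLF and encoding survive
    if not DIFF_START.search(diff):
        raise SystemExit(f"{diff_path.name}: no diff --git section")
    prefix = "".join(f"# {line}\n" for line in header).encode("utf-8")
    target = out_dir / f"{uid}.patch"
    target.write_bytes(prefix + diff)
    return target
```

Text-mode I/O is avoided on purpose: it may translate newlines, and decoding as UTF-8 fails on bytes that are not valid UTF-8.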

## The products — `<report dir>/patches/`

| file             | content                                                                                 |
| ---------------- | --------------------------------------------------------------------------------------- |
| `F<n>.patch`     | the raw diff git wrote (`F<n>.diff`), with a `#`-comment header above the first `diff --git` line. The header names the finding; the trust label, verified by a panel of agents (the independent verifier plus the fresh reviewer who challenges the diff for an attack path it opens, or a route it leaves open to the finding's exploit); the three claims and their evidence; the coverage notice when `untested` is true; and the one-line apply command. `git apply` ignores the header. |
| `F<n>.md`        | the note beside each unit. For a written patch: the same panel-of-agents trust label, the summary, claims, diffstat (a rename shown as `old => new`, a file's permission change named beside its path, a binary file sized as `(binary)`), tests run, the `git apply --check` outcome, and how to apply it, with the report path in that command shell-quoted so a space in a parent directory's name keeps the command pasteable. For a declined unit: how many attempts were made and that none passed the panel's review (or, when `confirmed` is false, that the review found the finding not exploitable as the report describes at this revision), the reason, any claim not made with confidence, the rejected attempt's diffstat (when the verifier reviewed a diff), and the original recommendation. For either: the attack paths the fresh reviewer reported, each under its kind, a set-aside one marked as not addressed here. |
| `PATCHES.md`     | the one-page index: patches written (each noted as verified by a panel of agents, with the coverage caveat flagged when `untested` is true); units with no patch (after how many attempts, or that the finding was not confirmed, and why); the paths the reviewers set aside; and the apply instructions. The trust label the user reads is always the panel's verification, never a "tested"/"untested" label. |
| `patches.jsonl`  | one record per unit: `id`, `status`, `base` (the revision every patch applies to), `patch`, `note`, `claims`, `untested`, `tests_run`, `reviewed_paths`, `attack_paths`, `attempts`, `confirmed`, `diffstat`, `apply_check`, `decline_reason`. |
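
Two pieces of that table are easy to get subtly wrong: the pasteable apply command and the fixed field set of a `patches.jsonl` record. A minimal sketch; `apply_command` is a hypothetical helper.

```python
import shlex

# The record's fields, in the order the table lists them.
JSONL_FIELDS = (
    "id", "status", "base", "patch", "note", "claims", "untested",
    "tests_run", "reviewed_paths", "attack_paths", "attempts",
    "confirmed", "diffstat", "apply_check", "decline_reason",
)


def apply_command(report_dir: str, uid: str) -> str:
    """One-line apply command, quoted for a POSIX shell."""
    path = f"{report_dir}/patches/{uid}.patch"
    return f'git -C "$(git rev-parse --show-toplevel)" apply {shlex.quote(path)}'
```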

On every run the script also:

- removes any `F<n>.patch` / `F<n>.md` an earlier run left in the folder that it did not write this time, so the folder always matches its index (a finding that earned a patch before and is declined now never keeps a stale, unlisted patch); other files in the folder are never touched;
- fences the report directory with a `.gitignore` containing `*` when it lacks one, so a stray `git add` never sweeps a suggested patch into a commit;
- validates every written patch read-only against the user's repository with `git apply --check` and records the result; a patch that no longer applies cleanly is reported, never dropped, because it was built against the recorded revision and the working tree may simply have moved;
- finally, removes the whole patch working ground: every scratch workspace (`scratch-F<n>`), then the `patch-<ts>` directory itself with `patches.json`, the prepared `findings/` and the raw diffs, and the `.claude-security-run/` directory above it when nothing else remains.

Each removal is fenced to that exact layout, and a path that cannot be removed is a printed warning, never a failed run. A fix run leaves only the `patches/` products behind.
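
Those housekeeping steps might look like the sketch below. The function names are hypothetical; the scratch workspaces sit directly under `patch-<ts>`.

```python
import re
import shutil
import subprocess
import sys
from pathlib import Path

UNIT_FILE = re.compile(r"F[0-9]{1,9}\.(patch|md)")
SCRATCH = re.compile(r"scratch-F[0-9]{1,9}")


def prune_stale(patches_dir: Path, written: set[str]) -> None:
    """Delete unit files not written this run; leave everything else alone."""
    for entry in list(patches_dir.iterdir()):
        if entry.is_file() and UNIT_FILE.fullmatch(entry.name) and entry.name not in written:
            entry.unlink()


def fence(report_dir: Path) -> None:
    """Add a catch-all .gitignore only when none exists."""
    gitignore = report_dir / ".gitignore"
    if not gitignore.exists():
        gitignore.write_text("*\n")


def apply_check(repo: Path, patch: Path) -> subprocess.CompletedProcess:
    """Run the read-only check and return its outcome instead of raising."""
    return subprocess.run(
        ["git", "-C", str(repo), "apply", "--check", str(patch.resolve())],
        capture_output=True, text=True, errors="replace",
    )


def remove_ground(ground: Path) -> None:
    """Remove scratch dirs, then patch-<ts>, then the run dir if now empty."""
    run_dir = ground.parent
    if run_dir.name != ".claude-security-run" or not ground.name.startswith("patch-"):
        print(f"warning: unexpected layout, not removing {ground}", file=sys.stderr)
        return
    # Scratch workspaces live directly under the working ground.
    scratches = [p for p in sorted(ground.glob("scratch-F*")) if SCRATCH.fullmatch(p.name)]
    for target in [*scratches, ground]:
        try:
            shutil.rmtree(target)
        except OSError as err:
            print(f"warning: could not remove {target}: {err}", file=sys.stderr)
    try:
        if not any(run_dir.iterdir()):
            run_dir.rmdir()
    except OSError as err:
        print(f"warning: could not remove {run_dir}: {err}", file=sys.stderr)
```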
