<!-- Audience: the Security Lead, which assembles a report from workflow findings and writes CLAUDE-SECURITY-RESULTS.md as the delivery step of the scan job. Load this file only when a scan reaches delivery. -->

# CLAUDE-SECURITY-RESULTS.md — report spec

The markdown report is the one artifact written as prose rather than generated. It is what a human actually reads, so it is written for a specific reader: an engineer who owns this code, is busy, and will decide in about ninety seconds whether to act on each finding.

`render_report.py` generates the machine-readable companions from `findings.json` and `votes.json`. Do not hand-write the JSONL, the SARIF, or the stamp, and do not restate the JSONL here — this file is the part a person reads.

## Shape

```markdown
# Claude Security results

<one paragraph: what was scanned (path, revision, mode, scope), when, at what
effort, and the headline: how many findings at what severities, or that there
were none. Read `revision.dirty` in the run dir's scan-meta.json: on `true`,
say the repository's working tree held uncommitted changes or untracked files
-- which ones is not recorded, so never name or explain them; on `null`, say
the tree state could not be determined; otherwise say nothing of it.>

## Coverage

<what was examined and what was not. Name the components. If the scope was
narrowed, say to what and why. If write_scan_meta.py reported a sparse
checkout (`revision.not_checked_out_dirs` in the run dir's scan-meta.json
holds the list), say that only the checked-out part of the repository was
scanned and name those tracked top-level directories as not checked out.
Say how many verification runs the panel took
(coverage.verificationRun), and name any candidate never verified and why:
lost on the way to a further run (coverage.lostCandidates), or handed to a run
that did not complete.
If coverage.researchersReturned is below coverage.researchersDispatched:
- say how many researchers did not return and that their reading is missing
  from this scan;
- name each entry of coverage.lostResearchers by its reading, with its reason
  quoted;
- with more than 10 entries, group them by reason instead, each group with
  what its researchers were sent to read;
- describe why a researcher did not return only by its recorded reason;
- wherever the report says what the research covered or read, including the
  "What was verified" section, credit only readings in coverage.returnedReadings.
Name every area the scan deliberately did NOT examine, and WHY: each entry of
coverage.skippedComponents carries the paths left out and the componentizer's
one-line reason (vendored, generated, documentation, and the like); a
directory skipped on purpose is disclosure, not failure, so state the reason
rather than letting the area silently vanish.
If coverage.prunedBuckets is non-empty, each entry is a group's (or
component's) name, as coverage.components lists it, followed by
":memory-and-unsafe", the research lens it went without. Write each name
whole and say plainly that none of that group's researchers was asked about
memory-safety bugs, whatever the tier. An entry for "change boundary" has no
coverage.components row: it is the researcher working outward from the
change, under the same rule over every changed file, not a second group. Give
only the workflow's reason: it decided from the language alone -- the changed
files' extensions on a changes or commit scan, the inventory's language on a
codebase scan -- before the group's researchers were briefed, because it took
the code to be all in managed languages. Do not add that the lens does not
apply to such code, and never describe the prune as something the researchers
or the panel did, or as a lens dropped because a finding was in hand. A group
with no entry kept the lens.
On a whole-repository scan the workflow requires the inventory to account for
every top-level directory, as scanned or as explicitly skipped, and
coverage.completenessCheckOutcome says whether that check ran:
- "checked": say the whole tree is accounted for;
- "partial": the inventory left some top-level directories in neither ledger
  and its answer was used as it stood. coverage.unaccountedTopLevelDirs names
  them; list every one and say plainly they were neither scanned nor skipped,
  because that is exactly the coverage a "no findings" would otherwise
  overstate;
- "not-checkable": the tree's directory list was not supplied, was unreadable,
  or was empty while the inventory named subdirectories
  (coverage.topLevelRejected says which). Say plainly that completeness could
  NOT be checked, since that check is what turns "no findings" into "clean"
  rather than "not examined";
- "not-applicable": a diff, commit, or scoped scan, whose target is the change
  or the scope, or a low-effort run with no inventory.
If coverage.inventoryFallback is set, the inventory's partition was not used
and the whole tree was read as one component instead of the matrix (complete,
but coarser). The reason is one of:
- "incomplete-partition": its answer would have credited coverage it never
  named, either a skip of the whole target or nothing but paths climbing out
  of the tree; the rejections are listed in coverage.inventoryRejected;
- "inventory-failed": it did not answer;
- "empty-partition": it answered with nothing.
For a changes or commit scan, say that the change was reviewed
rather than the repository, and give:
- the change, named in plain words (following `jobs/scan-changes.md`'s rules
  on the commit count and the branch) rather than by the commit ids in
  coverage.range;
- the changed files by group (coverage.components; coverage.diffFiles files of
  the coverage.changedFileCount the helper counted, coverage.diffLines lines);
- how many researchers were dispatched and how many returned
  (coverage.researchersDispatched, coverage.researchersReturned);
- the effort they were asked for (coverage.researchEffort: asked, not
  measured, since the model's runtime may apply its own).
Say that a flaw the change takes no part in is out of this review's scope and
left to a scan of the codebase, and list every entry of coverage.preExisting
as a candidate the panel judged real but predating the change.
When the base is the branch's own pushed copy, so that the diff holds only the
unpushed commits, say that the commits already pushed were not part of this
review.
If coverage.outsideScope is non-empty, say that the findings it names sit
outside the requested scope and are reported because the change reaches them.
If coverage.changedFilesRejected is set, the changed-file list could not be
read or loaded: quote the recorded value and say the change was reviewed as
one group whose researchers listed it themselves.
If coverage.changedFilesMiscounted is set, the list handed over disagreed with
the count: give both, say which list was reviewed (its reviewed field) and how
many files that was (coverage.diffFiles).
If a scoped scan collapsed to the proportionate single-researcher shape rather
than the full component matrix, say so: coverage.collapsed is "small-scope"
for a small scope at medium (give coverage.scopeFiles). That is a fast
targeted pass, still panel-verified, not an exhaustive read.
If a supplied scope size could not be read (coverage.scopeSizeRejected), quote
the recorded value and state its actual consequence for the tier that ran: at
medium, the scope was not treated as small, so the full pipeline ran instead
of the fast path, and an empty scope could not have been short-circuited.
Say how the run was sized when coverage.targetComponents is set: the target's
coverage.targetFiles tracked files, about coverage.targetComponents components
asked for (of roughly coverage.filesPerComponent files each, or larger when
the target holds more than coverage.componentCap components of that size),
at most coverage.componentCap kept.
Then say what the researchers themselves report not having read, as their
account rather than as fact. coverage.research.components lists, per
component, the paths its researchers declared not reached and why: summarize
them by directory with the reason, give a background tree one line (vendored
trees, and test and fixture trees under focus, are left as background, so they
are expected there and are not gaps), and name at most a handful of individual
files per component.
coverage.research.tree, when present, is that account checked against the
tracked files inside the components:
- how many were read to a conclusion;
- how many lie under a declared not-reached path;
- how many no researcher accounted for at all.
When coverage.research.capped is true an account was truncated, so at least
that many were read and at most that many are unaccounted. List
coverage.research.tree.unaccountedPaths (only the first of them; the count
covers them all), because a component nobody finished reading would otherwise
pass for a clean one. Files outside every component
(coverage.research.tree.outsideComponents) are the skipped and dropped areas
this section already names plus root files no component claims, not a
researcher's gap. When coverage.research is null or its tree is absent, that
check did not run; say nothing of it, though any declared paths still stand.
This section is what makes the rest of the report trustworthy: a reader who
knows what you did
not look at can calibrate everything else.>

## Findings

The `F<n>` in each heading is that finding's `id` from `findings.json`, copied exactly — the findings arrive already in report order, so never renumber, reorder, or invent an id. A gap in the numbering is a candidate the panel did not keep under that id; call it rejected only when a complete panel refuted it, never when coverage.adversarialCasualties, coverage.preExisting or coverage.lostCandidates (the last by candidate id) names it.

### F1 — <title> (HIGH, confidence medium)

**Impact.** <what an attacker gets. Lead with this: it is what decides
priority.>

**Where.** `path/to/file.py:123` in `function_name` — <cwe_id, then
"(also <other_cwe_ids>)" when the finding carries further CWEs>

**Link to the change.** <a changes or commit scan only: the finding's
via_change, the changed line that takes part in the attack and how, named by
file:line and never quoted; omit the line for a scan of the codebase>

**What.** <the vulnerability, in two or three sentences. Name the untrusted
source, the dangerous operation, and why nothing in between stops it.>

**Exploit scenario.** <a concrete walk-through. Not "an attacker could inject
SQL" -- what they send, what happens, what they get.>

**Preconditions.** <bullets: what must be true. Authentication? A non-default
config? Victim interaction? An empty list means none, which is worth saying.>

**Fix.** <what to change, in outcome terms. The root cause at the sink, not a
patch at one caller.>

**Verification.** <n>/3 lens verifiers confirmed.

### F2 — ...

## What was verified

<one paragraph: the pipeline that produced these findings, the votes each
survived, and the stamp's verification.status. If the status is anything other
than "verified", explain what it means in plain language and what to do about
it -- do not bury it. If the status is "verified" and a researcher did not
return, say that "verified" does not cover the missing readings.>
```
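
Two of the Coverage rules are mechanical enough to sketch: when lost researchers are listed one by one versus grouped, and how a name is recovered whole from coverage.prunedBuckets. The `coverage` keys come from the template; the function names and the output wording are for illustration, and the caller passes each coverage.lostResearchers entry's reading and reason as a pair.

```python
from collections import defaultdict

GROUP_THRESHOLD = 10  # more entries than this are grouped by reason
PRUNE_SUFFIX = ":memory-and-unsafe"


def lost_researcher_lines(coverage, lost):
    """Hypothetical helper: Coverage lines for researchers that did not return.

    lost holds one (reading, reason) pair per coverage.lostResearchers entry.
    """
    missing = coverage["researchersDispatched"] - coverage["researchersReturned"]
    if missing <= 0:
        return []
    lines = [f"{missing} did not return; their reading is missing from this scan."]
    if len(lost) <= GROUP_THRESHOLD:
        lines += [f'- {reading}: "{reason}"' for reading, reason in lost]
        return lines
    # One line per reason, naming what its researchers were sent to read.
    by_reason = defaultdict(list)
    for reading, reason in lost:
        by_reason[reason].append(reading)
    for reason, readings in by_reason.items():
        lines.append(f'- "{reason}": {", ".join(readings)}')
    return lines


def pruned_group_names(coverage):
    """Hypothetical helper: group names from prunedBuckets, each kept whole."""
    names = []
    for entry in coverage.get("prunedBuckets", []):
        # Strip only the known suffix, so a colon inside the name survives.
        if entry.endswith(PRUNE_SUFFIX):
            entry = entry[: -len(PRUNE_SUFFIX)]
        names.append(entry)
    return names
```

The recorded reason is copied into the line verbatim and nothing is inferred around it, which is the constraint the template puts on the prose.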

## Rules

**Severity is exploitability and impact, not confidence.** CRITICAL means severe impact with nothing in the attacker's way. HIGH means severe impact behind one real hurdle. MEDIUM means bounded impact, or serious impact behind several conditions. LOW means limited impact and demanding exploitation.

The severity in `findings.json` is final: where the panel's confirming voters rated a finding lower than its researchers did, the workflow already lowered it, and coverage.severityLowered names each such finding with both ratings. Say so in that finding's **Verification.** line, and do not restore the researchers' rating.

Uncertainty belongs in `confidence`, one of the words `low`, `medium`, or `high`, which the panel's vote clamps: only a unanimous panel earns `high`. The workflow has already lowered any other `high`, and `render_report.py` lowers it again if you raise it.

**Order by severity, then by confidence.** The reader stops partway down, so what matters belongs at the top. The findings already arrive in report order; keep that order rather than re-sorting.
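
The ordering can be sketched as a check rather than a sort, since the template forbids reordering findings. The function names are for illustration, and the check takes each finding's severity and confidence as a pair.

```python
SEVERITY_RANK = {"CRITICAL": 0, "HIGH": 1, "MEDIUM": 2, "LOW": 3}
CONFIDENCE_RANK = {"high": 0, "medium": 1, "low": 2}


def order_key(severity, confidence):
    return (SEVERITY_RANK[severity], CONFIDENCE_RANK[confidence])


def in_report_order(ratings):
    """Hypothetical check: severity decides first, confidence breaks ties."""
    keys = [order_key(severity, confidence) for severity, confidence in ratings]
    return all(a <= b for a, b in zip(keys, keys[1:]))
```

Under this key a HIGH finding at `low` confidence still comes before a MEDIUM finding at `high` confidence.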

**More than twenty findings are written in batches.** One call holding every finding can exceed the model's output limit, and a Write cut off there is refused whole. So the first Write holds the opening paragraph, Coverage, the first twenty findings and What was verified, and each further twenty go in with Edit, inserted above the `## What was verified` heading.
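
A minimal sketch of the batching, modeling the Write as a string and each Edit as an (old, new) replacement pair. The function names are hypothetical, and it assumes each finding is already rendered markdown ending in a blank line and that the heading occurs once in the file.

```python
BATCH_SIZE = 20
ANCHOR = "## What was verified"


def first_write(opening, findings, verified):
    """Hypothetical helper: opening and Coverage, first batch, closing section."""
    # Assumption: `opening` ends with the "## Findings" heading and a blank line.
    return opening + "".join(findings[:BATCH_SIZE]) + ANCHOR + "\n\n" + verified


def further_edits(findings):
    """Hypothetical helper: yield one (old, new) pair per further batch."""
    for start in range(BATCH_SIZE, len(findings), BATCH_SIZE):
        batch = "".join(findings[start:start + BATCH_SIZE])
        # Re-emit the heading after the batch so the next edit can find it.
        yield ANCHOR, batch + ANCHOR
```

Each batch lands directly above the heading, after every batch before it, so applying the edits in sequence preserves report order. Forty-five findings take one Write and two Edits.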

**Every finding cites a real `file:line`.** A finding pointing at the wrong line costs the reader more than a missed finding, because they lose trust in the rest of the report while chasing it.
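
The mechanical half of this rule can be sketched as a check that the cited line exists. The function name and the assumption that paths are relative to the repository root are illustrative; the check cannot tell whether the line is the right one, which still takes reading it.

```python
from pathlib import Path


def cites_existing_line(root, citation):
    """Hypothetical check: True when `file:line` names a line that exists."""
    # Split at the last colon, so a colon inside the path is left alone.
    path, sep, line = citation.rpartition(":")
    if not sep or not line.isdecimal():
        return False
    target = Path(root) / path  # assumption: paths are relative to the root
    if not target.is_file():
        return False
    with target.open(encoding="utf-8", errors="replace") as source:
        line_count = sum(1 for _ in source)
    return 1 <= int(line) <= line_count
```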

**A hard-coded credential finding gets no "Link to the change" line.** That is any finding carrying CWE-798, CWE-259, CWE-321 or CWE-671, in `cwe_id` or in `other_cwe_ids`: the changed line it would name is the credential, and the JSONL and SARIF already withhold that link.
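
A minimal sketch of the decision, combined with the template's rule that the line belongs to changes and commit scans only. The function and its `is_change_scan` parameter are hypothetical.

```python
CREDENTIAL_CWES = {"CWE-798", "CWE-259", "CWE-321", "CWE-671"}


def gets_link_to_change(finding, is_change_scan):
    """Hypothetical check: does this finding carry a "Link to the change" line?"""
    if not is_change_scan:
        return False  # a scan of the codebase omits the line
    cwes = {finding["cwe_id"], *(finding.get("other_cwe_ids") or [])}
    # One credential CWE in either field is enough to withhold the link.
    return cwes.isdisjoint(CREDENTIAL_CWES)
```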

**No control characters.** Only `\n` and `\t`. The report is read in a terminal, where an escape sequence can rewrite what a human sees. If a byte like that genuinely appears in the scanned source, describe it rather than reproducing it.
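
One way to check a draft, assuming "control character" means Unicode category `Cc` (the C0 range, DEL, and the C1 range). The function name is hypothetical, and it reports each hit as a code point so that the check describes the byte rather than reproducing it.

```python
import unicodedata


def control_characters(text):
    """Hypothetical check: (line number, code point) for each forbidden character."""
    hits = []
    # split("\n"), not splitlines(): splitlines() would consume "\r" and
    # several other control characters as line breaks and hide them.
    for number, line in enumerate(text.split("\n"), start=1):
        for char in line:
            # Assumption: category "Cc" defines the forbidden set, tab excepted.
            if char != "\t" and unicodedata.category(char) == "Cc":
                hits.append((number, f"U+{ord(char):04X}"))
    return hits
```

Under this reading a carriage return is forbidden too, so CRLF line endings fail the check.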

**No hedging, no padding.** Do not soften a real finding to be polite about the code, and do not inflate a nit to look thorough. "No findings" is a complete report, and writing it well — what you covered, what you did not — is more valuable than a page of maybes.

**The researchers' lenses are not the panel's.** A researcher's lens is a vulnerability category: either a single one, or every category its group kept. A panel voter's lens is reachability, impact, or defenses. Never present the panel's three as the researchers'.

**Never claim something ran that did not.** Nothing in a scan executes the repository's code: no tests were run, no exploit was fired, no proof-of-concept was validated. Every finding is derived from reading. Say so rather than implying a demonstration.

## Example of the bar

Not this:

> The code may be vulnerable to SQL injection. Consider using parameterized
> queries as a best practice.

This:

> **Impact.** Any unauthenticated caller of `GET /users?name=` can read every
> row of the `users` table, including password hashes and email addresses.
>
> **Where.** `api/app.py:3` in `get_user` — CWE-89
>
> **What.** `name` arrives from the query string in `handlers.py:41` and is
> interpolated into the SQL string with `%`. No escaping or validation runs on
> the path between them; the `validate_name` call in `handlers.py:38` checks
> length only.
>
> **Exploit scenario.** `GET /users?name=' OR '1'='1` makes the WHERE clause
> tautological and returns the full table in the JSON response.
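
A hypothetical reconstruction of the kind of code that example finding describes, to show why the payload is tautological. SQLite, the column names, the sample rows, and `get_user_fixed` are assumptions for illustration; a scan itself runs nothing of the kind.

```python
import sqlite3


def get_user(db, name):
    # The sink: `name` is interpolated into the SQL string with %.
    return db.execute("SELECT * FROM users WHERE name = '%s'" % name).fetchall()


def get_user_fixed(db, name):
    # Hypothetical fix at the sink: `name` is bound as a value, never parsed as SQL.
    return db.execute("SELECT * FROM users WHERE name = ?", (name,)).fetchall()


# Assumption: an in-memory SQLite table with made-up rows stands in for `users`.
db = sqlite3.connect(":memory:")
db.execute("CREATE TABLE users (name TEXT, email TEXT, password_hash TEXT)")
db.executemany(
    "INSERT INTO users VALUES (?, ?, ?)",
    [("alice", "alice@example.com", "h1"), ("bob", "bob@example.com", "h2")],
)

payload = "' OR '1'='1"
# The clause becomes: name = '' OR '1'='1', which is true for every row.
leaked = get_user(db, payload)
# No user is literally named the payload, so the bound query matches nothing.
blocked = get_user_fixed(db, payload)
```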
