---
name: install-cli
description: "Write the claude-security command to ~/.local/bin so you can run a scan by name from your shell."
disable-model-invocation: true
---

Run `python3 "${CLAUDE_PLUGIN_ROOT}/scripts/cli.py" --install` as one Bash command. Show its output exactly as printed. Do nothing else. If Claude Code does not allow the call, say so, and say that nothing was installed.
